# How agent identity works
Source: https://claude.com/docs/claude-tag/concepts/agent-identity

Claude Tag acts under its own service accounts in Slack channels, not as you. See how channel access is bounded, how credentials reach it, how Claude uses your personal connectors for your own tasks in a channel, and why DMs differ.

Claude Tag's identity depends on where you message it.

In Slack channels, and in [group DMs](#group-dms) that include Claude, Claude acts with its own service accounts, rather than as a specific user. An organization Owner [provisions this identity](/docs/claude-tag/admins/setup-overview#give-claude-access-to-your-tools), so Claude has its own account in each system it works in: the Claude app in Slack, the Claude GitHub App on GitHub, and a service account in every other connected tool. Actions it takes are attributed to those accounts; for example, posts come from the Claude app and pull requests show the Claude GitHub App as the author. Claude can also use your own claude.ai connectors for a task you hand it in a channel, after you allow it. See [Personal connectors in a channel](#personal-connectors-in-a-channel).

In one-to-one direct messages (DMs) between `@Claude` and a user who has connected a Claude account, the session runs on [the individual's own claude.ai account](#direct-message-channels), with their personal connectors. A pull request opened from a DM is authored by the Claude GitHub App, the same as in channels, though the session can only work with repositories connected on that user's own account. An Owner can turn off DMs for the whole organization; see [Allow or disable direct messages](/docs/claude-tag/admins/restrict-access#allow-or-disable-direct-messages). For DMs from users who haven't connected a Claude account, see [Direct messages from members without a Claude account](/docs/claude-tag/admins/restrict-access#direct-messages-from-members-without-a-claude-account).

> [!NOTE]
>
> How Claude behaves in channels (its standing instructions, plugins, and channel memory) is configured separately from its identity; see [custom instructions](/docs/claude-tag/admins/attach-to-scope#add-custom-instructions), [plugins](/docs/claude-tag/admins/add-connections#attach-plugins), and [memory](/docs/claude-tag/users/memory) for more information.

## Channel sessions

When Claude works on a channel task, the request moves through three places:

* The ask happens in your Slack workspace, when a user tags Claude to do something or a scheduled task starts.
* The work Claude does runs in a sandbox, an isolated working environment built for the thread.
* The agent's credentials for any additional Claude Tag connectors, such as GitHub or a data warehouse, reach those systems to pull the required information. An organization Owner sets up those credentials as part of [provisioning the identity](/docs/claude-tag/admins/setup-overview#create-accounts-for-claude%E2%80%99s-other-tools).

The diagram below traces one request through this process.

![Diagram showing the request path across three zones, labeled your Slack workspace, Anthropic's infrastructure, and your systems. A task mentioned in the Slack workspace runs in a session sandbox in the middle zone, one sandbox per thread, holding no stored credentials. Outbound requests pass to Agent Proxy, which injects the credential drawn from the credential store; a request that no rule, domain entry, or environment network access setting allows is blocked. Credentialed requests reach your systems, like an issue tracker, a data warehouse, monitoring, or any HTTP API. A dashed return path shows results posting back in the thread, as Claude.](https://mintcdn.com/claude-ai/y3Hxae32FdEU67_n/images/claude-tag/diagrams/request-path.svg?fit=max\&auto=format\&n=y3Hxae32FdEU67_n\&q=85\&s=0cf396f807a5bc0ed4aec73a9feb5d06)

**1. Tag Claude in a channel**

A user asks Claude to chart last week's signups or fix a deploy test. The task gets a session in a thread under the message.

**2. The session sandbox starts**

Claude does the work in an isolated environment built for this thread, reading files, writing documents, and running code. The credentials you provision aren't placed in the sandbox. They are injected at the proxy.

**3. The request crosses Agent Proxy**

When the work needs something outside the sandbox, like querying a warehouse, the request crosses Agent Proxy, the network boundary between the sandbox and everything else. Agent Proxy checks it against the rules an admin configured, and decides whether it proceeds and what credential, if any, travels with it.

**4. Agent Proxy attaches a credential**

A matching credential comes from the credential store, which keeps the credentials of the [connectors](/docs/claude-tag/admins/add-connections) an admin added. Once saved, a credential is never displayed again; Agent Proxy retrieves it only at the moment of injection and attaches it to the request at the boundary, outside the sandbox.

**5. The result posts back, as Claude**

The credentialed request reaches your system, like the warehouse, and the result returns to the thread.
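
Steps 2 through 4 can be sketched in a few lines to show why the sandbox never holds the credential. This is a minimal model, not Agent Proxy's implementation: `Request`, `CREDENTIAL_STORE`, `inject_credential`, and the hostname are all hypothetical, and the allow check from step 3 is left out.

```python
from dataclasses import dataclass, replace
from urllib.parse import urlsplit


@dataclass(frozen=True)
class Request:
    """Hypothetical outbound HTTP request."""
    url: str
    credential: str | None = None


# Hypothetical store, keyed by host. Only proxy-side code reads it.
CREDENTIAL_STORE = {"warehouse.example.com": "example-token"}


def inject_credential(request: Request) -> Request:
    """Return the request to forward, with a credential if one matches."""
    token = CREDENTIAL_STORE.get(urlsplit(request.url).hostname)
    if token is None:
        return request  # no matching credential, so nothing is attached
    # Build a copy, so the sandbox's own object never contains the secret.
    return replace(request, credential=token)


sandbox_request = Request("https://warehouse.example.com/signups")
forwarded = inject_credential(sandbox_request)
print(sandbox_request.credential is not None)  # False
print(forwarded.credential is not None)  # True
```

The lookup happens only at injection time, and only the forwarded copy carries the secret.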

### Agent Proxy

Anthropic runs Agent Proxy for Anthropic-hosted environments. It's separate from a [self-hosted Agent Proxy](/docs/claude-tag/concepts/security-and-data#what-a-self-hosted-agent-proxy-sends-to-anthropic), which you run in your own network.

Agent Proxy checks the destination of each outbound request it receives, other than a GitHub API request or a git operation, against three allow layers. A request goes through if any one of them allows it and no [blocked domain](/docs/claude-tag/admins/add-connections#block-a-domain) stops it. A host that none of them allows is blocked.

If you allow only some methods or paths on a domain, the environment's network access no longer applies to the requests Agent Proxy receives for that domain. For example, if you allow only `GET` on `example.com`, `POST` is blocked there even if the environment allows everything. Limiting the methods or paths on a [`*` entry](/docs/claude-tag/admins/add-connections#allow-all-hosts) leaves the environment's network access in effect.
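
The difference between limiting a named domain and limiting a `*` entry is easy to miss, so here is a rough sketch of it. `DomainEntry` and `allowed` are hypothetical names, hosts are matched exactly, and only method limits are modeled; paths, credentials, and blocked domains are left out.

```python
from dataclasses import dataclass
from typing import Optional


@dataclass(frozen=True)
class DomainEntry:
    """Hypothetical domain entry: an exact hostname, or "*" for all hosts."""
    host: str
    methods: Optional[frozenset[str]] = None  # None means no method limit


def allowed(method: str, host: str, entries: list[DomainEntry],
            env_allows_host: bool) -> bool:
    # A matching entry that permits this method allows the request.
    for entry in entries:
        if entry.host in (host, "*") and (
            entry.methods is None or method in entry.methods
        ):
            return True
    # A limit on this exact host turns off the environment fallback.
    # A limit on "*" doesn't, because its host never equals a real hostname.
    limited = any(e.host == host and e.methods is not None for e in entries)
    return env_allows_host and not limited


named = [DomainEntry("example.com", frozenset({"GET"}))]
wildcard = [DomainEntry("*", frozenset({"GET"}))]
print(allowed("POST", "example.com", named, True))  # False
print(allowed("POST", "example.com", wildcard, True))  # True
```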

| When the destination | Result |
| :- | :- |
| Is a [blocked domain](/docs/claude-tag/admins/add-connections#block-a-domain) that applies to the channel, and no domain entry or connector at a [narrower scope](/docs/claude-tag/admins/attach-to-scope#allowed-and-blocked-domains) allows it | The proxy blocks the request. |
| Matches a credential's rule (its [allowed websites](/docs/claude-tag/admins/add-connections#set-allowed-websites)), and no allowed domain takes priority, [as one can over a federated connection](/docs/claude-tag/admins/federated-access/troubleshooting#requests-from-claude-arrive-with-no-token) | The proxy attaches that credential and forwards the request. The credential isn't placed in the sandbox. |
| Is an [allowed domain](/docs/claude-tag/admins/add-connections#allow-a-host-without-a-credential) that applies to the channel, requested with an HTTP method and path its domain entry allows, and either matches no credential or [takes priority over one](/docs/claude-tag/admins/federated-access/troubleshooting#requests-from-claude-arrive-with-no-token) | The proxy forwards the request without a credential. |
| Is allowed by the network access setting of the [environment](/docs/claude-tag/concepts/glossary#environment) the [scope](/docs/claude-tag/concepts/glossary#scope)'s sessions run on, and no domain entry limits that host | The proxy forwards the request without a credential. |
| Matches none of these | The proxy blocks the request. |
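
The table can be read as a decision function. The sketch below assumes the rows are checked top to bottom and that each condition has already been reduced to a yes or no; `Facts`, `Outcome`, `decide`, and the field names are hypothetical.

```python
from dataclasses import dataclass
from enum import Enum


class Outcome(Enum):
    BLOCK = "block"
    WITH_CREDENTIAL = "forward with credential"
    NO_CREDENTIAL = "forward without credential"


@dataclass(frozen=True)
class Facts:
    """Hypothetical, precomputed facts about one request's destination."""
    blocked_domain: bool = False
    allowed_at_narrower_scope: bool = False
    matches_credential: bool = False
    entry_allows_request: bool = False  # host, method, and path all allowed
    entry_takes_priority: bool = False  # allowed domain outranks the credential
    environment_allows: bool = False
    entry_limits_host: bool = False


def decide(f: Facts) -> Outcome:
    # Assumption: the first matching row wins.
    if f.blocked_domain and not f.allowed_at_narrower_scope:
        return Outcome.BLOCK  # row 1
    if f.matches_credential and not f.entry_takes_priority:
        return Outcome.WITH_CREDENTIAL  # row 2
    if f.entry_allows_request and (
        not f.matches_credential or f.entry_takes_priority
    ):
        return Outcome.NO_CREDENTIAL  # row 3
    if f.environment_allows and not f.entry_limits_host:
        return Outcome.NO_CREDENTIAL  # row 4
    return Outcome.BLOCK  # row 5: deny by default


print(decide(Facts(matches_credential=True)).value)  # forward with credential
print(decide(Facts()).value)  # block
```

Only one branch attaches a credential, and the fallthrough blocks, so a destination nobody configured or allowed stays unreachable.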

A new environment's network access level defaults to **Limited access**, so a fresh setup can reach a documented set of package registries and developer hosts before an admin has configured anything. The [cloud environments documentation](https://code.claude.com/docs/en/cloud-environments#default-allowed-domains) lists the covered hosts. To narrow that default, pin an environment with a stricter level, such as **No access**.

The same rules apply to code Claude runs in the sandbox, like `curl` or a `fetch` call: a request is blocked unless its host is allowed by one of the layers above.

Agent Proxy carries HTTP and HTTPS only. A protocol that isn't HTTP, such as SSH or a database's native wire protocol, can't cross the proxy even to an allowed host.
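
In other words, an allowed host is necessary but not sufficient. A minimal sketch, assuming the protocol can be read from a URL scheme; `can_cross_proxy` and the hostname are hypothetical, and one set stands in for all three allow layers.

```python
from urllib.parse import urlsplit

PROXIED_SCHEMES = {"http", "https"}


def can_cross_proxy(url: str, allowed_hosts: set[str]) -> bool:
    """Hypothetical check: both the protocol and the host must qualify."""
    parts = urlsplit(url)
    return parts.scheme in PROXIED_SCHEMES and parts.hostname in allowed_hosts


hosts = {"db.example.com"}  # hypothetical allowed host
print(can_cross_proxy("https://db.example.com/query", hosts))  # True
print(can_cross_proxy("postgresql://db.example.com:5432/app", hosts))  # False
print(can_cross_proxy("ssh://db.example.com", hosts))  # False
```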

For the endpoints and addresses your network team may need to allowlist, see [Network requirements](/docs/claude-tag/admins/network-requirements).

### How a host gets allowed

A host that none of the three layers above allows is blocked, and Claude names the blocked host in the thread so an admin can add it; see [Give Claude access to your tools](/docs/claude-tag/admins/add-connections).

In an Anthropic-hosted environment, a GitHub API request or a git operation doesn't go through those layers. It goes through a separate GitHub proxy. See [Network egress](/docs/claude-tag/concepts/security-and-data#network-egress) for what governs those requests instead.

### Web search vs. network requests

Claude can search the web from a channel without any domain entry. Web search uses [Anthropic's built-in web search tool](https://platform.claude.com/docs/en/agents-and-tools/tool-use/web-search-tool), which runs on Anthropic's servers rather than as code in the channel's sandbox.

The sandbox sends nothing new for a search. Search requests travel to Anthropic the same way the session's model traffic already does, and the searching happens server-side. The [Agent Proxy](#agent-proxy) rules don't apply to web search.

Searching and opening a page are different actions. A search returns content from the pages it matches, which Claude reads and cites, so it can answer from a page that search surfaced. Opening a URL, whether one you pasted or one a search returned, is a fetch from the sandbox, and the host has to be allowed. That is why Claude can quote a page it found through search and still report that it can't open the same link.

In an Anthropic-hosted environment, Claude can open a page with its built-in fetch tool or with a command it runs in the sandbox:

* **Fetch tool**: pages Claude opens with its fetch tool follow the [environment's network access setting](/docs/claude-tag/admins/add-connections#broad-web-access-through-the-environment). Domain entries, blocked domains, and connectors don't apply to them.
* **Command**: when a command such as `curl` sends a request through Agent Proxy, the [Agent Proxy](#agent-proxy) rules apply to that request.
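
Search, the fetch tool, and a command each consult different settings, so they can give different answers for the same host. A simplified sketch: `Action`, `reaches`, and the hostnames are hypothetical, and the command branch ignores credentials, method and path limits, and narrower-scope overrides.

```python
from enum import Enum, auto


class Action(Enum):
    SEARCH = auto()
    FETCH_TOOL = auto()
    COMMAND = auto()  # such as curl, sent through Agent Proxy


def reaches(action: Action, host: str, env_hosts: set[str],
            entry_hosts: set[str], blocked_hosts: set[str]) -> bool:
    if action is Action.SEARCH:
        return True  # runs server-side, so no proxy rules are consulted
    if action is Action.FETCH_TOOL:
        return host in env_hosts  # only the environment's setting applies
    # Simplified proxy rules: blocked domains first, then the allow layers.
    if host in blocked_hosts:
        return False
    return host in entry_hosts or host in env_hosts


# Hypothetical setup: a domain entry allows the host, the environment doesn't.
for action in Action:
    print(action.name, reaches(action, "docs.example.com", set(),
                               {"docs.example.com"}, set()))
# SEARCH True
# FETCH_TOOL False
# COMMAND True
```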

The web search capability setting in your organization's claude.ai admin settings governs claude.ai chat. It doesn't govern Claude Tag sessions, in channels or DMs. If Claude reports that it can't reach a host from a channel in an Anthropic-hosted environment, give the channel an [environment that allows the host](/docs/claude-tag/admins/add-connections#broad-web-access-through-the-environment). For requests that go through Agent Proxy, you can add a [domain entry](/docs/claude-tag/admins/add-connections#add-a-domain) instead.

### Agent access

What Claude can reach in a channel comes from the [connectors, repositories, and plugins](/docs/claude-tag/admins/add-connections) an admin applies to that channel, to its workspace, or to all of Slack, either directly or through a bundle. Anyone in the channel gets the same capability, and the same request can do more in `#platform-eng` than in a general channel.
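
A minimal sketch of that lookup, assuming the three scopes simply add up; `APPLIED`, `BUNDLES`, `channel_access`, the workspace name, and the connector names are hypothetical. The function takes no requester argument, which is why everyone in the channel gets the same result.

```python
# Hypothetical bundle: one name that expands to several items.
BUNDLES = {"oncall-bundle": {"monitoring", "issue-tracker"}}

# Hypothetical assignments, keyed by the scope an admin applied them to.
APPLIED = {
    "slack": {"issue-tracker"},
    "workspace:acme": {"warehouse"},
    "channel:#platform-eng": {"oncall-bundle"},
}


def channel_access(workspace: str, channel: str) -> set[str]:
    # Assumption: access is the union of all three scopes.
    access: set[str] = set()
    for scope in ("slack", f"workspace:{workspace}", f"channel:{channel}"):
        for item in APPLIED.get(scope, set()):
            access |= BUNDLES.get(item, {item})  # expand bundles
    return access


print(sorted(channel_access("acme", "#platform-eng")))
# ['issue-tracker', 'monitoring', 'warehouse']
print(sorted(channel_access("acme", "#general")))
# ['issue-tracker', 'warehouse']
```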

This design has four consequences.

* **Configure once.** Everyone in the scope can use the access as soon as an admin applies it.
* **Predictability.** What the channel's access lets Claude do never changes based on who asked.
* **Personal connectors are separate.** A shared channel session uses only the Claude Tag connectors an admin applied, which hold service-account credentials. Claude [uses the connectors on your own claude.ai account](#personal-connectors-in-a-channel) only for your own tasks, after you allow it.
* **Clean audit.** Actions the channel session takes in connected tools show up under a service account your security team already knows how to reason about.

That service-account identity is also how Claude appears wherever it acts. In Slack, it posts as the Claude app. On GitHub, commits and pull requests show the Claude GitHub App, and pull requests link back to the Slack thread they came from. In every other connected service, actions appear under the service account an admin provisioned, in that service's audit log.

### Personal connectors in a channel

A channel session works with the access an admin applied to the channel, so the [connectors on your own claude.ai account](/docs/connectors/getting-started) are not part of it. When a task you hand Claude needs something only your connectors can reach, Claude can use your connector for that part of the work, and it asks you before it starts. The work runs with your permissions and is recorded under your name. Requests other people make to Claude in the task's thread run with the channel's own access, not with your connectors. Claude is designed to take direction from you, treating what other people post in the thread as information for the task rather than as instructions.
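
One way to picture the choice is as a lookup on who is asking and what the work needs. This is a sketch, not the product's logic: `Task`, `access_for`, the return strings, and the user and system names are hypothetical.

```python
from dataclasses import dataclass


@dataclass
class Task:
    owner: str  # the person who handed Claude the task


CHANNEL_SYSTEMS = {"warehouse"}  # hypothetical admin-applied access
PERSONAL = {"dana": {"drive"}}  # hypothetical personal connectors


def access_for(system: str, requester: str, task: Task, approved: bool = False) -> str:
    if system in CHANNEL_SYSTEMS:
        return "channel access"  # no personal connector needed
    # Only the task owner's own requests can use their connectors.
    if requester == task.owner and system in PERSONAL.get(requester, set()):
        return f"personal connector: {requester}" if approved else "ask first"
    return "unavailable"


task = Task(owner="dana")
print(access_for("drive", "dana", task))  # ask first
print(access_for("drive", "dana", task, approved=True))  # personal connector: dana
print(access_for("drive", "lee", task, approved=True))  # unavailable
```

Approval changes the answer only for the task owner; another person in the thread still gets the channel's access and nothing more.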

[Personal connectors in channels](/docs/claude-tag/concepts/personal-connectors) covers how you approve connector use, when Claude holds a result for your review before posting, what other people in the channel see, and how to stop a task.

## Direct message channels

A one-to-one DM with Claude works differently from a channel. A DM session runs on your own claude.ai account, the same way a Claude Code session on the web does. It uses your own connectors and credentials, and results are attributed to you, except pull requests, which the Claude GitHub App authors from DMs too. Compare the diagram below with the channel path above.

![Diagram showing how a DM session reaches your systems. A message to Claude in a direct message runs in a session sandbox, in a zone labeled Anthropic's infrastructure, the same engine as a channel session, but it runs with your identity. From there it reaches your systems through your own connectors and accounts, like GitHub or Drive, using your own credentials. A dashed return path shows results posting back in the DM, as you.](https://mintcdn.com/claude-ai/5JFKyLlO7sHMMf5J/images/claude-tag/diagrams/dm-identity.svg?fit=max\&auto=format\&n=5JFKyLlO7sHMMf5J\&q=85\&s=d4089034f46e4a760f9fac9d36a689cc)

The table lines up the two paths on the four dimensions that differ.

| Dimension | In a channel | In a one-to-one DM |
| :- | :- | :- |
| Acts as | Its own service accounts | You |
| Access | The access an admin applied to the channel | Your personal connectors |
| Attribution | The agent's accounts, in each tool's audit log | Your name, except pull requests, which the Claude GitHub App authors |
| Billing | The organization | Your seat |

Two of those differences are worth spelling out.

* **Connectors.** A DM session can use the [connectors on your account](/docs/connectors/getting-started), including MCP servers you've added.
* **Billing.** DM usage bills to your seat rather than the organization's service key.

DM work runs under your credentials, so it can reach only what your own accounts can, and most of it is attributed to you. Pull requests are the exception to attribution: Claude authors them as the Claude GitHub App from DMs too, so a repository's history shows the same author either way. The repositories a DM session can reach are still only the ones connected on your own account.
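
Reach and authorship are separate questions for a pull request, as this small sketch shows. `open_pull_request`, its parameters, and the repository names are hypothetical, and raising `PermissionError` is only a stand-in for an unreachable repository.

```python
CHANNEL_REPOS = {"acme/platform"}  # hypothetical, applied by an admin
USER_REPOS = {"acme/notes"}  # hypothetical, connected on your account


def open_pull_request(repo: str, from_dm: bool) -> dict[str, str]:
    # Reach depends on where the request came from.
    reachable = USER_REPOS if from_dm else CHANNEL_REPOS
    if repo not in reachable:
        raise PermissionError(f"{repo} isn't reachable from here")
    # Authorship doesn't: it's the same app either way.
    return {"repo": repo, "author": "Claude GitHub App"}


print(open_pull_request("acme/notes", from_dm=True)["author"])
# Claude GitHub App
print(open_pull_request("acme/platform", from_dm=False)["author"])
# Claude GitHub App
```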

Use channels for shared work and DMs for personal tasks, or for data you'd rather access under your own authenticated identity than a shared channel credential.

## Group DMs

In a group DM that includes Claude, Claude acts with its own service accounts, using the connections an admin set for the workspace and the organization. The work bills to the organization. Claude can also use the connectors on your claude.ai account for a task you ask for, after you allow it, as described in [Personal connectors in a channel](#personal-connectors-in-a-channel).
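
A group DM therefore sits closer to a channel than to a one-to-one DM. A sketch that lines up all three, assuming the DM user has connected a Claude account and leaving out approved personal-connector use; `Identity`, `identity_for`, and the string labels are hypothetical.

```python
from dataclasses import dataclass


@dataclass(frozen=True)
class Identity:
    """Hypothetical summary of how a session runs."""
    acts_as: str
    access_from: tuple[str, ...]
    billed_to: str


def identity_for(conversation: str) -> Identity:
    if conversation == "channel":
        return Identity("service accounts",
                        ("channel", "workspace", "organization"), "organization")
    if conversation == "group_dm":
        # Same identity and billing as a channel, without channel-level access.
        return Identity("service accounts",
                        ("workspace", "organization"), "organization")
    if conversation == "dm":
        # Assumption: the user has connected a Claude account.
        return Identity("you", ("personal connectors",), "your seat")
    raise ValueError(f"unknown conversation type: {conversation}")


print(identity_for("group_dm").billed_to)  # organization
print(identity_for("dm").billed_to)  # your seat
```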

[Use Claude Tag in a group DM](/docs/claude-tag/users/group-dms) covers how to add Claude and what differs from a channel. If you're an admin, [Group DMs](/docs/claude-tag/admins/restrict-access#group-dms) covers how a group DM's membership can change whether Claude answers, and which settings stop Claude from answering there.

## Related resources

* [Security and data handling](/docs/claude-tag/concepts/security-and-data): where credentials are stored, what leaves your tenant, and what runs unattended
* [Give Claude access](/docs/claude-tag/admins/add-connections): provision the access this page describes
* [Restrict where Claude Tag operates](/docs/claude-tag/admins/restrict-access): narrow where this agent identity is allowed to act