# Data lifecycle and deletion
Source: https://claude.com/docs/claude-tag/concepts/data-lifecycle

What Claude Tag stores on Anthropic's side, how long session transcripts and memory are kept, and what disconnecting a workspace, uninstalling the app, deleting a Slack channel, removing a scope, or leaving the organization does to that data.

Claude Tag keeps a record of its work on Anthropic's side, separate from the messages in your Slack workspace. This page is for an Owner, a member who manages privacy settings, or a security reviewer who needs to know what that record contains, how long Anthropic keeps it, and which actions in Slack or in your Claude admin settings delete it. For each action, the tables below say what is deleted and whether Claude keeps responding, because the two don't always go together.

## What Anthropic stores

There are two copies of the work Claude does in Slack. The messages, canvases, files, bookmarks, and pins in Slack stay in Slack under your workspace's own retention settings. Anthropic doesn't remove them when Claude-side data is deleted, and can't once the app is uninstalled, so delete those in Slack. Sessions in a self-hosted environment can also leave files on your runners, as described in [How long data is kept](#how-long-data-is-kept). On Anthropic's side, Claude Tag stores the following for each paired workspace.

| What | What it contains |
| :- | :- |
| Session transcripts | The record of one thread's, channel's, or direct message's work. A transcript holds the messages Claude was shown in the conversation and who sent them, files attached there, earlier versions of messages that were later edited, what Claude retrieved while working (Slack search results, messages it read in channels it's in, and data from connected tools), and everything Claude said and did |
| Memory | The notes Claude saves for each channel, the workspace notes it saves from public channels, and separate notes for each direct-message conversation. See [What Claude Tag remembers](/docs/claude-tag/users/memory) |
| Routines | The scheduled and run-once tasks set up in channels or in direct messages, with their instructions and run history |
| Scopes and their settings | Each workspace and channel [scope](/docs/claude-tag/concepts/glossary#scope), with its custom instructions, version setting, and the bundles and access applied there |
| Bundles and connectors | The [bundles](/docs/claude-tag/concepts/glossary#bundle), connectors, and credentials set up for Claude Tag. They belong to your organization, not to a workspace |
| Account links | The link between each member's Slack account and their Claude account, and the tokens that link uses |
| Published artifacts | Pages a session published to claude.ai. See [Artifact visibility](/docs/claude-tag/concepts/security-and-data#artifact-visibility) |
| The app's installation credential | The token the Claude app uses to read and post in your Slack workspace |

Deleting or editing a message or file in Slack doesn't remove it from a transcript that already includes it. Messages from other people in the conversation, including guests, become part of the transcript the same way and are held as your organization's data.

For what Anthropic can keep when sessions use a [self-hosted Agent Proxy](/docs/claude-tag/concepts/security-and-data#what-a-self-hosted-agent-proxy-sends-to-anthropic), see [network events](#network-events-from-a-self-hosted-agent-proxy), [usage records](#usage-records-for-a-self-hosted-agent-proxy), and [other records](#other-records-anthropic-keeps-for-a-self-hosted-agent-proxy).

## How long data is kept

Routines that haven't ended, memory, scopes, and account links are kept until one of the actions on this page deletes them. Session transcripts are kept the same way, unless a retention period deletes them.

Claude Tag has its own retention setting, **Retention period for Claude Tag sessions**, in the **Data retention** section of [**Organization settings > Data and privacy**](https://claude.ai/admin-settings/data-privacy-controls). The setting requires the Enterprise plan. It's separate from the other retention periods in that section, and it can delete only Claude Tag sessions and sessions they start. See [Delete inactive sessions automatically](#delete-inactive-sessions-automatically).

After your organization sets a period of 30 days or more, the setting can delete sessions that have been inactive for longer than that period, along with their transcripts. Some sessions are kept longer, as listed under [Delete inactive sessions automatically](#delete-inactive-sessions-automatically).

* **Included**: archived sessions, sessions that use a member's [personal connectors](/docs/claude-tag/concepts/personal-connectors), and sessions that the actions on this page leave in place
* **Not deleted by this setting**: chats, projects, other sessions, memory, and the artifacts a session published

If a deleted session was still [following another channel](/docs/claude-tag/concepts/how-it-works#what-claude-can-do-in-other-channels), [subscribed to a pull request](/docs/claude-tag/users/proactivity#follow-a-pull-request), or [watching a published page](/docs/claude-tag/users/use-cases/create-artifacts#comment-on-the-page-to-ask-for-changes), that activity can stop without notice.

When the **Retention period for Claude Tag sessions** setting deletes a session that ran in a [self-hosted environment](https://code.claude.com/docs/en/self-hosted-environments), it deletes the copy that Anthropic stores.

* **Files on your runners**: the setting doesn't delete what a session left there, such as its local transcript, a copy of Claude's [memory](/docs/claude-tag/users/memory), uploaded files, and repository clones. Delete those files yourself, or start a runner with the [`--remove-session-state`](https://code.claude.com/docs/en/self-hosted-environments-reference#runner-cli-flags) flag to have it delete most of them when a session ends. The flag leaves the copy of memory and the repository clones that the runner reuses. The [actions that delete Claude-side data](#what-each-action-does-to-claude-side-data) leave these files too. To keep a later session from reading these files, give each session its own fresh container, as [Harden your deployment](https://code.claude.com/docs/en/self-hosted-environments-deploy#harden-your-deployment) describes.
* **Unpushed work**: if a runner still holds a session when the setting deletes it, the runner stops the session. As at the end of any session, it normally removes any local branch or working tree that it set up for that session alone. Unpushed work can be lost unless your [`post-session` hook](https://code.claude.com/docs/en/self-hosted-environments-configuration#post-session) saves it.
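
A `post-session` hook could save unpushed work along these lines. This is a minimal sketch, not a supported hook: the `save_unpushed_work` helper, its arguments, and the output file names are hypothetical, and how the runner calls a hook and tells it where the repository is are covered in the hook's own documentation. It assumes the repository has at least one commit and that the destination is storage that outlives the session.

```bash
# Hypothetical helper: copy a repository's local state somewhere durable.
# $1: path to the repository, $2: destination directory (both assumed inputs)
save_unpushed_work() {
  local repo="$1" dest="$2"
  mkdir -p "$dest" || return 1
  # Resolve to an absolute path, because git -C changes the working directory.
  dest=$(cd "$dest" && pwd) || return 1

  # All local branches plus HEAD, which covers commits that were never pushed.
  git -C "$repo" bundle create "$dest/branches.bundle" --branches HEAD || return 1
  # Staged and unstaged changes to tracked files.
  git -C "$repo" diff --binary HEAD > "$dest/uncommitted.patch" || return 1
  # Names only (not contents) of untracked files that aren't ignored.
  git -C "$repo" ls-files --others --exclude-standard > "$dest/untracked.txt"
}
```

The sketch records untracked files by name only, so copy any you need separately. Whatever the hook saves is on your infrastructure, so it's yours to delete later.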

Your organization's custom data retention setting for chats, projects, and artifacts doesn't apply to Claude Tag transcripts or memory. It does apply to artifacts a Claude Tag session published, which follow the same retention rules as your organization's other shared artifacts. If your organization has another retention period that covers cloud sessions, that period can also delete Claude Tag sessions.

Sessions Claude stops using are archived, not deleted. That includes a thread's session after someone sends [`@Claude !restart`](/docs/claude-tag/users/commands#restart-a-stuck-or-wrong-context-session), a session that closed because the thread's first message was deleted, and the channel-level sessions Claude replaces after about an hour of quiet or about a day of age. An archived session keeps its full transcript until the channel's or workspace's data is deleted, until a retention period for sessions deletes the session, or until the session is [deleted through the Compliance API](#delete-a-session-through-the-compliance-api).

Letting a plan lapse, turning Claude Tag off, or no longer using it doesn't delete anything on its own, although a retention period for sessions can still delete inactive sessions. To delete a workspace's data when you stop using Claude Tag, [disconnect the workspace](/docs/claude-tag/admins/workspaces#revoke-a-pairing) or uninstall the app. On Enterprise Grid, an uninstall [doesn't always delete the data](#actions-in-slack).

When an action in [the tables below](#what-each-action-does-to-claude-side-data) deletes data, deletion starts right away and completes in the background. After data is deleted, by one of those actions or by the **Retention period for Claude Tag sessions** setting, copies can remain in routine backups for a limited period before they age out.

### Delete inactive sessions automatically

On the Enterprise plan, your organization can have Claude Tag's thread, channel, and direct message [sessions](/docs/claude-tag/concepts/glossary#session) in Slack deleted after 30 to 36,500 days without activity, including sessions already past the period. You can't exempt a channel or person. Deleted sessions can't be recovered, and people aren't notified.

An Owner can set the period, and so can a member whose [custom role](https://claude.ai/admin-settings/roles) sets **Privacy** to **Can manage**. A member whose role sets **Privacy** to **Can view** can see the saved period.

Go to [**Organization settings > Data and privacy**](https://claude.ai/admin-settings/data-privacy-controls) and find the **Retention period for Claude Tag sessions** row in the **Data retention** section. Make one of these changes, click **Apply changes**, and then click **Confirm changes**:

* **Start**: select **Days** in the row's unit menu and enter the days
* **Change**: enter the new number of days
* **Stop**: select **Off** in the row's unit menu

Owners and [Claude Tag admins](/docs/claude-tag/admins/restrict-access#delegate-claude-tag-administration) can also see the saved period on the **Retention policy** row in [**Organization settings > Claude Tag**](https://claude.ai/admin-settings/claude-tag). That row's **Edit** button links to the row in **Data and privacy**. For a Claude Tag admin, the button works only if their role also includes **Privacy**: **Can view** opens the saved period, and **Can manage** lets them change it.

> [!NOTE]
>
> If an Owner sees neither the **Retention period for Claude Tag sessions** row nor the **Retention policy** row after finishing [setup](/docs/claude-tag/admins/setup-overview), your organization doesn't have access.

Deletion can start within an hour of saving and can take up to 30 additional days, as described in [How long do you store my organization's data?](https://privacy.claude.com/en/articles/7996866-how-long-do-you-store-my-organization-s-data) Turning Claude Tag off doesn't stop deletion. These details determine what the setting deletes and what to expect afterward:

* **Activity**: a message, reaction, edit, or button click that reaches Claude, or work Claude does in the session. Viewing a session in Slack doesn't count. A separate session that Claude starts for part of a task counts only its own activity, so it can be deleted while its thread is still in use.
* **After a delete**: an old thread, or a channel with **Respond automatically** on, may need a mention before Claude responds again, as when it [stops reading a channel](/docs/claude-tag/users/when-claude-responds#when-claude-stops-reading-a-channel). Members may need to allow their [personal connectors](/docs/claude-tag/concepts/personal-connectors) in a channel again. A paused routine that ran in a deleted session may need to be set up again. Work that a session hasn't pushed from a self-hosted runner can be lost.
* **Not deleted**: Slack messages and files, memory, artifacts, [network events](/docs/claude-tag/admins/audit#what-the-activity-page-lists), routines, and the ongoing session of a routine that's on
* **Not covered**: the [earlier Claude in Slack](/docs/claude-tag/concepts/glossary#the-earlier-claude-in-slack), and one-to-one direct message sessions that a member starts while their Claude account is connected through another organization or a personal plan
* **Can stay past the period**: for example, sessions from early access, runs of older routines, and coding sessions that Claude starts on a member's own account from a direct message
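
The timing rules above can be sketched as a small calculation. The `retention_status` helper and its labels are hypothetical, and it models only sessions the setting covers, without the exceptions in the list.

```bash
# Hypothetical helper: where a covered session stands against the period.
# $1: period in days, or "off"
# $2: days since the session's last activity
retention_status() {
  local period="$1" idle="$2"
  if [ "$period" = off ]; then
    echo "kept"
    return 0
  fi
  # The setting accepts 30 to 36,500 days.
  if [ "$period" -lt 30 ] || [ "$period" -gt 36500 ]; then
    echo "invalid period: $period" >&2
    return 1
  fi
  if [ "$idle" -le "$period" ]; then
    echo "kept"
    return 0
  fi
  echo "eligible"
}

retention_status 90 45    # kept
retention_status 90 400   # eligible
```

The second call shows that a session that was already far past the period becomes eligible once the period is set.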

## What each action does to Claude-side data

The first table covers actions taken in Slack, and the second covers actions taken in Claude. "Claude-side data" means the items listed under [What Anthropic stores](#what-anthropic-stores). If your organization has a [retention period](#how-long-data-is-kept), it can later delete sessions that these actions don't delete. For example, archiving a channel deletes nothing, but its sessions can be deleted once they've been inactive for longer than the period.

### Actions in Slack

| Action | Claude-side data | Does Claude keep responding? |
| :- | :- | :- |
| A Slack admin uninstalls the Claude app from a workspace | Deleted, the same as [disconnecting the workspace](#actions-in-claude), plus the app's installation credential for that workspace. Bundles, and routines members set up in one-to-one direct messages, stay. On Enterprise Grid, if the Grid is connected to Claude and an org-wide installation also includes the workspace, the data might not be deleted. To have it deleted, ask a Slack Org Owner or Org Admin to remove the workspace from the org-wide installation before you uninstall. To keep it, leave the workspace's own installation in place | No, unless the Grid is connected to Claude and an org-wide installation also includes the workspace |
| On Enterprise Grid, a Grid admin removes an org-wide installation of the app, from the whole Grid or from one of its workspaces | Nothing is deleted. To delete the data, an Owner disconnects the Grid, or a workspace that has its own pairing, in your Claude admin settings | No |
| A channel is deleted in Slack | Deleted: that channel's sessions and transcripts, including earlier sessions Claude had archived there, its channel memory, and its scope with the routines and artifacts that belong to it. Workspace notes Claude saved from a public channel aren't tied to the channel and stay until you delete them or disconnect the workspace, as does anything created under the workspace scope rather than the channel's own | Not applicable |
| A channel is archived in Slack | Nothing is deleted. Unarchiving the channel picks its memory, routines, and sessions back up | Not while the channel is archived |
| A public channel is made private | Nothing is deleted. Claude archives the channel's earlier sessions. The channel's notes stay with the channel, and workspace notes Claude saved from it while it was public stay shared; see [Channel and workspace memory](/docs/claude-tag/users/memory#channel-and-workspace-memory) | Yes |
| Someone removes Claude from a channel with `/remove @Claude` | Nothing is deleted. The channel's memory, routines, and past sessions stay on record, and re-adding Claude picks them back up. The channel's routines keep firing while Claude is out of the channel but can't post there | No |
| Someone edits a message Claude read | Claude receives the edit as a note, and the transcript keeps both the earlier and the edited text | Yes |
| Someone deletes a reply in a thread | Nothing is removed from the transcript, and Claude isn't notified | Yes |
| Someone deletes a thread's first message | Claude stops working in that thread. The session closes and is archived with its transcript, including the deleted message | No. Start a new thread to continue |
| Someone deletes a file they attached in a thread Claude worked in | The copy Claude took into the session stays with the session and its transcript | Yes |
| A member's Slack account is deactivated | Nothing is deleted. Their account link, direct-message conversations and notes, and their messages in channel transcripts stay. Channel routines they created keep running, and routines they set up in one-to-one direct messages keep running until they're removed from your Claude organization | Not to that member |
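
The two uninstall rows depend on a combination of conditions, which this sketch restates as a lookup. The `uninstall_outcome` helper, its arguments, and its output wording are hypothetical; it only mirrors the first two rows of the table and doesn't query Slack or Claude.

```bash
# Hypothetical helper: outcome of removing the app, per the table's first two rows.
# $1: which installation is removed ("workspace" or "org-wide")
# $2: is the Grid connected to Claude? ("yes" or "no")
# $3: does an org-wide installation also include the workspace? ("yes" or "no")
uninstall_outcome() {
  case $1 in
    org-wide)
      echo "data: kept; responding: no"
      ;;
    workspace)
      # The exception applies only when both Grid conditions hold.
      if [ "$2" = yes ] && [ "$3" = yes ]; then
        echo "data: might not be deleted; responding: yes"
      else
        echo "data: deleted; responding: no"
      fi
      ;;
    *)
      echo "unknown installation: $1" >&2
      return 1
      ;;
  esac
}

uninstall_outcome workspace yes yes   # data: might not be deleted; responding: yes
uninstall_outcome workspace yes no    # data: deleted; responding: no
```

The difference between the two calls is why the workspace has to leave the org-wide installation before you uninstall, if you want its data deleted.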

### Actions in Claude

| Action | Claude-side data | Does Claude keep responding? |
| :- | :- | :- |
| An Owner [disconnects a workspace](/docs/claude-tag/admins/workspaces#revoke-a-pairing) | Deleted: the workspace's sessions and transcripts, including members' direct-message conversations there; its channel, workspace, and direct-message memory; the routines set up in its channels and the artifacts published from them; its scopes with their instructions and bundle bindings; and members' account links. On Enterprise Grid, members' account links stay while another workspace in that Grid, or the Grid itself, is still connected to your organization. The Slack app and its installation credential stay so a workspace admin can pair again, and bundles, routines members set up in one-to-one direct messages, and what Claude posted in Slack stay too. Pairing the same workspace to the same organization again within a few minutes can cancel the deletion | Stops in channels immediately. One-to-one direct messages keep working on each member's own Claude account until the deletion removes that member's account link |
| An Owner disconnects an Enterprise Grid | The same as disconnecting a workspace, for every workspace in the Grid that doesn't have its own workspace pairing, plus the app's installation credentials for those workspaces. Workspaces you paired individually stay connected and keep their data until you disconnect them. Until you've disconnected all of them, some data from the rest of the Grid can stay too, such as members' account links, and the sessions, memory, and routines in channels shared across the Grid's workspaces | Stops in the affected workspaces |
| An Owner removes a channel's scope with **Remove this scope** in the **⋯** menu of the channel's page | Deleted: the channel's sessions and transcripts recorded up to that moment, including threads still in progress, its memory, its routines, and the artifacts published from it. The Slack channel itself is unchanged | Yes, where the channel's workspace has its own setting on, or has no setting of its own and the **Slack** page's setting is on. Claude stays in the channel and, when tagged again, starts fresh under the access it inherits from the workspace. To stop it as well, first run `/remove @Claude` |
| An Owner or a Claude Tag admin turns off a workspace's **Enable Claude Tag in this workspace** switch, a channel's **Enable Claude Tag in this channel** switch, or **Respond in all channels** (or **Respond in channels**) on the **Slack** page, or an Owner turns off **Enable Claude Tag in Slack** for the organization or [direct messages](/docs/claude-tag/admins/restrict-access#allow-or-disable-direct-messages) | Nothing is deleted. Turning the setting back on resumes with the existing memory, routines, and sessions | No, where the setting is off |
| An Owner or a [Claude Tag admin](/docs/claude-tag/admins/restrict-access#delegate-claude-tag-administration) removes a place from a bundle's **Where it applies** list, or deletes a bundle | Removing a place removes the binding, and deleting a bundle deletes its credentials everywhere it applied. Memory, routines, and transcripts are unaffected | Yes, without that access |
| An Owner deletes entries from a scope's memory files, or someone in the channel tells Claude to forget an entry | The entry is removed from what Claude reads and from the memory files view. Earlier versions of the scope's memory remain stored with the scope until the scope's data is deleted | Yes |
| An Owner deletes a channel's routine from the [**Scheduled work** tab](/docs/claude-tag/admins/audit#what-the-activity-page-lists), or someone asks Claude to delete a routine in the channel or direct message where it was set up | The routine and the sessions it ran are deleted. Pausing a routine there, or disabling it from the channel, keeps it on record | Yes |
| A member selects **Disconnect** in the Claude app's **Home** tab in Slack | Removes the link between their Slack and Claude accounts and revokes the tokens Claude Tag held for them. Their earlier direct-message conversations and notes, and channel work they started, aren't deleted; those go with the workspace | In channels, yes. One-to-one direct messages and personal connectors stop working for that member until they reconnect |
| A member is removed from your Claude organization | Nothing is deleted. They lose access within minutes, and routines they set up in one-to-one direct messages are turned off. Their account link, direct-message conversations, and notes stay until the workspace is disconnected | Not to that member |
| A member deletes their own Claude account | On Team and Enterprise plans, deleting an individual account doesn't remove the Claude Tag data your organization holds about that member, including their direct-message conversations and notes and their account link. A member who wants the link and its tokens removed can select **Disconnect** in Slack before deleting their account | Not to that member |
| Your Claude organization is deleted | All Claude Tag data for every paired workspace is deleted as part of the organization deletion. The Slack app isn't uninstalled by this, and its installation credential remains until the app is uninstalled, so uninstall it from each workspace in Slack as well. Some records about a self-hosted Agent Proxy have no set expiry; see [usage records](#usage-records-for-a-self-hosted-agent-proxy) and [other records](#other-records-anthropic-keeps-for-a-self-hosted-agent-proxy) | No |
| Your organization adopts Zero Data Retention or another restricted compliance configuration after pairing | Nothing already stored is deleted. Disconnect each workspace to delete its data | No. Claude stops responding in Slack and new pairings are refused; see [Restricted compliance settings block Claude Tag](/docs/claude-tag/admins/troubleshooting#restricted-compliance-settings-block-claude-tag) |

## Direct messages

A direct-message conversation with Claude is stored the same way a channel thread is: as a session with a transcript, together with the notes Claude keeps for that conversation. Both are deleted when the workspace the member messaged Claude from is disconnected, when the app is [uninstalled from that workspace](#actions-in-slack), or when your Claude organization is deleted. They aren't deleted when the member selects **Disconnect** in Slack, when the member's Claude account is deleted on a Team or Enterprise plan, or when an Owner turns off direct messages.

Routines a member set up in a one-to-one direct message belong to that member's Claude account. The member can ask Claude in that direct message to delete one. These routines are turned off when the member is removed from your Claude organization, and disconnecting the workspace doesn't delete them.

When a member first opens a direct message with Claude, Claude writes a welcome that suggests channels based on the member's recent public-channel activity. That welcome runs as a short session that is stored like any other.

## Network events from a self-hosted Agent Proxy

Network events are the entries in the **Network events** export on the [**Activity** page](/docs/claude-tag/admins/audit#what-the-activity-page-lists). Anthropic can keep them, on a [best-effort basis](/docs/claude-tag/admins/audit#what-the-network-events-export-can-miss), for outbound requests Claude makes through [Agent Proxy](/docs/claude-tag/concepts/agent-identity#agent-proxy) or through a [self-hosted Agent Proxy](/docs/claude-tag/concepts/security-and-data#what-a-self-hosted-agent-proxy-sends-to-anthropic). This covers Claude Tag sessions and the sessions and routines they start. Organizations with some compliance settings get no network events.

For requests that go through a self-hosted Agent Proxy, Anthropic can keep a network event for each request it allows and for most requests it refuses. Events have these contents:

* **Every event**: the host; for a [check](/docs/claude-tag/concepts/security-and-data#request-details-a-self-hosted-agent-proxy-sends-to-anthropic) on one request, its method and its path without the query string; Anthropic's decision and the reason for a refusal; the rule and credential that applied, including the credential's name; the time; and IDs for the session, its Slack threads, the members who posted in them, and the Claude accounts that own and started the session. An event holds no headers.
* **A request the proxy forwards**: the event holds no response status and no body.
* **GitHub traffic the proxy relays to Anthropic**: the event also holds the response status and up to the first 4 KB of the request body and of the response body. On a best-effort basis, Anthropic removes common secret patterns from both bodies, and removes from the response body the credential values it added.
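
To get a rough preview of which parts of a request these rules keep, you could apply the same cut yourself. This sketch isn't Anthropic's code: the helper name and the example URL are hypothetical, and it assumes a plain URL with no port or user info.

```bash
# Hypothetical helper: print the host and the path without the query string.
event_target() {
  local rest="${1#*://}" host path   # drop the scheme
  rest=${rest%%\?*}                  # drop the query string
  host=${rest%%/*}
  path=${rest#"$host"}
  printf '%s %s\n' "$host" "${path:-/}"
}

event_target "https://api.example.com/v1/items/42?token=abc"
# api.example.com /v1/items/42
```

A value in the query string drops out of the recorded path, while a value embedded in the path itself stays.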

If your organization has a data retention period that applies to network events, Anthropic deletes each network event after that period or after 7 days, whichever is later. Otherwise, Anthropic can keep them until your organization is deleted. If you [delete a session through the Compliance API](#delete-a-session-through-the-compliance-api), Anthropic can delete its network events sooner. Other ways of deleting a session can leave them in place.
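
The "whichever is later" rule amounts to taking the larger of your period and 7 days. A minimal sketch, with a hypothetical `network_event_days` helper that ignores earlier deletion through the Compliance API:

```bash
# Hypothetical helper: how long a network event can be kept.
# $1: applicable retention period in days, or "none"
network_event_days() {
  if [ "$1" = none ]; then
    echo "until the organization is deleted"
  elif [ "$1" -gt 7 ]; then
    echo "$1"
  else
    echo 7   # 7 days is the floor
  fi
}

network_event_days 3      # 7
network_event_days 30     # 30
network_event_days none   # until the organization is deleted
```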

### Usage records for a self-hosted Agent Proxy

For a request that uses a credential saved in your organization's settings, including one that holds only a secret reference, Anthropic can also keep a usage record, separate from network events. A usage record holds identifiers, such as the session ID, the credential ID, the member's account ID, and the Slack team, channel, and thread IDs, along with the credential's service type, Anthropic's decision, and a keyed hash of the host. It holds no path, headers, or body. Usage records don't follow your data retention period and have no set expiry.

### Other records Anthropic keeps for a self-hosted Agent Proxy

These records apply to claude.ai/code sessions as well as Claude Tag sessions:

* **Service logs**: Anthropic logs the proxy's calls and can keep a copy in its analytics systems. The logs hold details such as the time, status, user agent, connecting network address, and organization, environment, session, and account IDs, and in some cases the destination.
* **Agent Proxy keys**: Anthropic keeps each key's label, creator, and dates, but not the key itself, until your organization is deleted. It keeps a record of each revoked key or token with no set expiry.
* **Other records**: Anthropic copies details of saved credentials to its analytics systems, such as their allowed hosts, type, creator, and last use, but not the secret. It can also keep records with identifiers for fetches, pushes, and pull requests through Anthropic-managed git; for credential sign-in failures; and for tokens it issues for model calls. Fetch and push records can include a hash of the repository name. Pull request records include the repository and branch names.

Service logs and the records of fetches, pushes, and pull requests don't follow your data retention period.

## Delete data or request deletion

These controls delete Claude Tag data, listed from the largest scope to the smallest:

* **Disconnect a workspace or an Enterprise Grid** under **Connected workspaces** on the **Slack** page, or uninstall the app from the workspace in Slack. To open the **Slack** page, select the **Slack** row on the **Channels** tab under **Claude's access** at [`claude.ai/admin-settings/claude-tag`](https://claude.ai/admin-settings/claude-tag). Deletes that workspace's data, apart from the items that [the action tables](#what-each-action-does-to-claude-side-data) list as staying. On Enterprise Grid, an uninstall [doesn't always delete it](#actions-in-slack). See [Revoke a pairing](/docs/claude-tag/admins/workspaces#revoke-a-pairing)
* **Remove a channel's scope**: open the channel from the **Channels** tab under **Claude's access**, then select **Remove this scope** in the page's **⋯** menu, if the menu lists it. Deletes that channel's data recorded so far
* **Set a retention policy**, where your organization has the setting. Deletes inactive sessions. See [Delete inactive sessions automatically](#delete-inactive-sessions-automatically)
* **Delete memory files**: open the workspace's page from the **Channels** tab (or a channel's page, when that channel has memory of its own), choose **View memory files** from its **⋯** menu if the menu lists it, pick a file, then select **Delete**. Deleting requires the Owner role. You can also tell Claude in the channel to forget an entry. See [Check and correct what Claude Tag remembers](/docs/claude-tag/users/memory#check-and-correct-what-claude-tag-remembers)
* **Delete a routine**: an Owner deletes a channel's routine from the **Scheduled work** tab. You can also ask Claude to delete a routine in the channel or direct message where it was set up. See [Audit Claude Tag activity](/docs/claude-tag/admins/audit)

There is no control in Slack or in your Claude admin settings that deletes a single thread's transcript on its own. On the Enterprise plan with the Compliance API enabled, you can [delete a session through the API](#delete-a-session-through-the-compliance-api). For a deletion request these controls don't cover, contact your account team or [privacy@anthropic.com](mailto:privacy@anthropic.com).

Claude Tag session transcripts and memory aren't included in your organization's data exports. If your organization is on the Enterprise plan and has the [Compliance API](https://platform.claude.com/docs/en/api/compliance) enabled, you can list Claude Tag sessions and read their transcripts through the API.

### Delete a session through the Compliance API

On the Enterprise plan with the [Compliance API](https://platform.claude.com/docs/en/manage-claude/compliance-api-access) enabled, you can delete a Claude Tag session, with its transcript, by its ID. The endpoint that deletes sessions is in beta. The call needs a Compliance Access Key with the `delete:compliance_user_data` scope, which a primary owner or organization owner selects when [creating the key](https://platform.claude.com/docs/en/manage-claude/compliance-api-access). The same scope lets a key delete chats, files, projects, and code artifacts, so a key that already has it can delete Claude Tag sessions too.

A thread can have more than one session, for example after someone sends [`@Claude !restart`](/docs/claude-tag/users/commands#restart-a-stuck-or-wrong-context-session). To delete a thread's sessions:

1. In the [list of remote sessions](https://platform.claude.com/docs/en/manage-claude/compliance-sessions#retrieve-remote-sessions), find the `id` of each session whose `slack` field has the thread's `channel_id` and `thread_id`, archived sessions included. For example, the thread that starts at `https://example.slack.com/archives/C0456EFGH/p1700000000000100` has the `channel_id` `C0456EFGH` and the `thread_id` `1700000000.000100`, which is the number after `p` with a period before its last six digits. A link to a reply has the `thread_id` as its `thread_ts` parameter.
2. In your terminal, send this request for each `id`, with the key in `ANTHROPIC_COMPLIANCE_ACCESS_KEY`:

   ```bash theme={null}
   curl --request DELETE "https://api.anthropic.com/v1/compliance/apps/sessions/remote/cse_01SdWvXyZaBcDeFgHjKmNp9Q" \
     --header "anthropic-version: 2026-10-21" \
     --header "x-api-key: $ANTHROPIC_COMPLIANCE_ACCESS_KEY"
   ```

   A `200` response confirms that the session is deleted, which can't be undone.
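
The link conversion in step 1 can be scripted. This is a minimal sketch that assumes links in the `/archives/<channel>/p<digits>` form shown above; the `slack_thread_ids` helper and the reply link are hypothetical.

```bash
# Hypothetical helper: print "channel_id thread_id" for a Slack message link.
slack_thread_ids() {
  local url="$1" rest channel_id thread_id digits seconds
  rest=${url%%\?*}              # drop the query string
  rest=${rest#*/archives/}      # leaves <channel>/p<digits>
  channel_id=${rest%%/*}
  case $url in
    *thread_ts=*)
      # A link to a reply carries the thread ID in its thread_ts parameter.
      thread_id=${url#*thread_ts=}
      thread_id=${thread_id%%&*}
      ;;
    *)
      # Otherwise, put a period before the last six digits after "p".
      digits=${rest##*/p}
      seconds=${digits%??????}
      thread_id=$seconds.${digits#"$seconds"}
      ;;
  esac
  printf '%s %s\n' "$channel_id" "$thread_id"
}

slack_thread_ids "https://example.slack.com/archives/C0456EFGH/p1700000000000100"
# C0456EFGH 1700000000.000100
slack_thread_ids "https://example.slack.com/archives/C0456EFGH/p1700000123000200?thread_ts=1700000000.000100"
# C0456EFGH 1700000000.000100
```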

A session whose `slack` field doesn't name the thread might also have worked in it. If `thread_id` is `null`, the session belongs to a whole channel or direct message, and it can hold messages from the threads there and answer in them. To remove a thread's messages from such a session, delete that session too, which deletes its work in every thread.
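
One way to keep the two kinds of session apart is to label them before you delete anything. This sketch assumes you've already flattened the session list into tab-separated lines of `id`, `channel_id`, and `thread_id`, and that whole-channel sessions carry a `channel_id`. That input format, the `sessions_for_thread` helper, and the sample IDs are hypothetical.

```bash
# Hypothetical helper: label candidate sessions for one thread.
# stdin (assumed format): id<TAB>channel_id<TAB>thread_id
# $1: channel_id, $2: thread_id
sessions_for_thread() {
  awk -F '\t' -v c="$1" -v t="$2" '
    $2 != c { next }
    # Append "" so the thread IDs compare as strings, not as numbers.
    ($3 "") == (t "") { print "thread", $1 }
    $3 == "null"      { print "whole-channel", $1 }
  '
}

printf '%s\t%s\t%s\n' \
  cse_a C0456EFGH 1700000000.000100 \
  cse_b C0456EFGH null \
  cse_c C0456EFGH 1700000999.000300 |
  sessions_for_thread C0456EFGH 1700000000.000100
# thread cse_a
# whole-channel cse_b
```

Review the `whole-channel` lines separately, because deleting one affects every thread it worked in.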

Deleting a session has these effects:

* **Transcript**: the API stops returning the session and its transcript. Some data about the session stays.
* **Work in progress**: Claude stops the work it's doing in the session, and output that isn't saved yet is lost.
* **Slack**: messages and files in Slack stay. When someone mentions Claude in the thread, Claude starts a new session that reads the thread again, including Claude's earlier replies. To keep a message out of the new transcript, delete the message in Slack first.
* **Memory and artifacts**: the notes Claude saved and the artifacts the session published stay.
* **Routines**: a routine that runs in the session isn't deleted. It can continue in a new session, or be paused or turned off. Check a channel's routines in the [**Scheduled work** tab](/docs/claude-tag/admins/audit#what-the-activity-page-lists).
* **Self-hosted runners**: files that the session left on your runners stay, so delete those yourself. Work that the session hasn't pushed can be lost.

These responses don't confirm a deletion:

* **`404`**: the call deleted nothing, and the session can still exist. Check the ID, and that the key covers the session's organization.
* **`409`** with the error code `remote_session_not_deletable`: the API doesn't delete that session, such as one that isn't a Claude Tag session, and left it as it was. If the session was still starting, try again later. If your organization has [HIPAA readiness](https://platform.claude.com/docs/en/manage-claude/api-and-data-retention#hipaa-readiness) enabled, use a key that's restricted to that organization.
* **`503`**: the session might not be deleted. If the response's `x-should-retry` header is `true`, send the request again.
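
A script can wrap the request so that only a `200` counts as success. This is a sketch rather than an official client: the URL, headers, status codes, and error code come from this page, while the `delete_session` helper, the three-attempt limit, and the wait times are assumptions. It also assumes the error code appears as text in the response body.

```bash
# Hypothetical helper: delete one session and report whether it's confirmed.
# Returns 0 only for a 200 response. Needs ANTHROPIC_COMPLIANCE_ACCESS_KEY.
delete_session() {
  local id="$1" attempt=1 code headers body result
  headers=$(mktemp) || return 1
  body=$(mktemp) || return 1

  while :; do
    code=$(curl --silent --request DELETE \
      "https://api.anthropic.com/v1/compliance/apps/sessions/remote/$id" \
      --header "anthropic-version: 2026-10-21" \
      --header "x-api-key: $ANTHROPIC_COMPLIANCE_ACCESS_KEY" \
      --dump-header "$headers" --output "$body" --write-out '%{http_code}')
    # Retry only a 503 that asks for it. The limit and waits are assumptions.
    if [ "$code" = 503 ] && [ "$attempt" -lt 3 ] &&
      grep -qi '^x-should-retry: *true' "$headers"; then
      sleep $((attempt * 5))
      attempt=$((attempt + 1))
    else
      break
    fi
  done

  case $code in
    200) result="deleted" ;;
    404) result="not confirmed: check the ID and the key's organization" ;;
    409)
      if grep -q remote_session_not_deletable "$body"; then
        result="not deleted: remote_session_not_deletable"
      else
        result="not confirmed: HTTP 409"
      fi
      ;;
    *) result="not confirmed: HTTP $code" ;;
  esac

  rm -f "$headers" "$body"
  printf '%s %s\n' "$id" "$result"
  [ "$code" = 200 ]
}
```

For example, `delete_session cse_01SdWvXyZaBcDeFgHjKmNp9Q >> deletions.log` appends one result line for that session to a log file of your choosing. Check each ID before you run it, because a deletion can't be undone.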

## Audit records for deletions

Disconnecting a workspace or an Enterprise Grid, and removing a channel's scope, are recorded in your organization's audit log, which you read through the [Compliance API](https://platform.claude.com/docs/en/api/compliance). Deletions that start in Slack, such as deleting a channel or uninstalling the app, aren't recorded there, and neither is a member's **Disconnect** in the **Home** tab. Sessions that the [**Retention period for Claude Tag sessions** setting](#delete-inactive-sessions-automatically) deletes aren't recorded there either.

A deletion through the Compliance API can appear in the same audit log as a [`ccr_session_deleted` activity](https://platform.claude.com/docs/en/manage-claude/compliance-activity-feed). A missing entry doesn't mean the deletion failed, because the session might still have been deleted.

## Related resources

* [Security and data handling](/docs/claude-tag/concepts/security-and-data): sandbox isolation, credential storage, and artifact visibility
* [Manage workspaces and versions](/docs/claude-tag/admins/workspaces#revoke-a-pairing): the Disconnect control and what it deletes
* [Restrict where Claude Tag operates](/docs/claude-tag/admins/restrict-access#quiet-or-remove-claude-tag): the ways to quiet or remove Claude, and which keep data
* [What Claude Tag remembers](/docs/claude-tag/users/memory): reading, correcting, and deleting memory
* [Audit Claude Tag activity](/docs/claude-tag/admins/audit): scheduled work, memory files, and network events