# Claude Tag for Claude Code users
Source: https://claude.com/docs/claude-tag/concepts/for-claude-code-users

Which parts of a Claude Code setup carry into Claude Tag, which move to admin settings, and how Slack threads map to sessions.

Claude Tag runs the same engine as Claude Code. When you tag `@Claude` in Slack with a task, a session starts in a sandbox that your organization configures, not on your machine. That sandbox is the same infrastructure that runs [Claude Code on the web](https://code.claude.com/docs/en/web-quickstart), described in [Compute and the sandbox](/docs/claude-tag/concepts/security-and-data#compute-and-the-sandbox).

If you use Claude Code on the web, a session works the way a web session does, from a fresh clone of your repository rather than from files on your machine. The `CLAUDE.md` files and skills you checked into that repository apply in the session as they do in a web session.

If you run Claude Code in your terminal, your local settings don't reach a Claude Tag session, because the session runs in the sandbox and can't read your machine. Most of those settings have a channel-wide counterpart that an admin sets, and a few have no counterpart at all. This page shows what happens when a session starts, which admin settings replace your local ones, and how Slack threads map to sessions.

## What happens when a session starts

A session begins with a fresh sandbox and no repository checked out. Your repository's Claude Code configuration takes effect only after Claude clones the repository, which happens when your message names a repository that an admin has [granted to the channel](/docs/claude-tag/admins/configure-github#grant-repository-access).

| Step | What applies |
| :- | :- |
| You tag `@Claude` with a task | Your message is the task, and Claude starts work in a sandbox with no repository |
| Your message names a granted repository | Claude clones it into the sandbox |
| The clone completes | `CLAUDE.md`, `.claude/CLAUDE.md`, `.claude/rules/*.md`, and the skills in `.claude/skills/` [load into the session](/docs/claude-tag/admins/configure-github#what-loads-from-a-repository) |

[Hooks](https://code.claude.com/docs/en/hooks) in the repository's `.claude/settings.json` don't run in the session.
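
To check a repository path against that list, you can write the rule out as a small function. This is a minimal sketch, not Claude Tag's loader. The name `in_load_list` and the sample paths are hypothetical.

```python
from pathlib import PurePosixPath


def in_load_list(path: str, repo_cloned: bool) -> bool:
    """Hypothetical helper: is this repository path in the table's load list?"""
    # Nothing from the repository applies until the clone completes.
    if not repo_cloned:
        return False
    if path in ("CLAUDE.md", ".claude/CLAUDE.md"):
        return True
    p = PurePosixPath(path)
    # The table's .claude/rules/*.md pattern, as written.
    if p.parent == PurePosixPath(".claude/rules") and p.suffix == ".md":
        return True
    # The table lists the skills in .claude/skills/.
    return p.parts[:2] == (".claude", "skills") and len(p.parts) > 2


# The rule file name here is a hypothetical example.
print(in_load_list(".claude/rules/style.md", repo_cloned=True))  # True
print(in_load_list("CLAUDE.md", repo_cloned=False))  # False
```

The `repo_cloned` check comes first because a message that names no granted repository gets none of these files, however they are laid out.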

## Local settings versus admin settings

A session reads configuration from your repository, not from your machine. The `CLAUDE.md` files and skills you checked into the repository load when Claude clones it, as described in [What happens when a session starts](#what-happens-when-a-session-starts).

The settings on your machine never load into a session, because the sandbox can't read your machine. That includes your `~/.claude` directory, your personal `settings.json`, your shell environment, and the MCP servers you configured locally. Those settings still apply when you run Claude Code in your terminal.

### Admin counterparts for local settings

The table shows what takes the place of each setting from your machine. Where a counterpart exists, an admin sets it for the whole channel.

| Claude Code setting on your machine | In Claude Tag |
| :- | :- |
| `/model` | An admin sets the [default model per channel](/docs/claude-tag/admins/customize#choose-the-model-for-a-scope), and you can [switch models in a thread](/docs/claude-tag/users/models). |
| `/fast` | Once an Owner [allows fast mode](/docs/claude-tag/admins/customize#allow-fast-mode), you [turn it on for one thread](/docs/claude-tag/users/models#run-a-thread-in-fast-mode) with `@Claude !fast`. |
| Effort level | Not configurable. Sessions run at the model's default effort. |
| MCP servers in `.mcp.json` | Not loaded, even when `.mcp.json` is checked into the repository. A session reaches external services only through the [connections an admin set for the channel](/docs/claude-tag/admins/add-connections), and each connection holds that service's credentials. |
| Secrets and API keys in your environment | An admin provisions them as channel connections. Credentials are [added to requests at the network layer](/docs/claude-tag/concepts/agent-identity#agent-proxy), outside the sandbox. |
| Environment variables | An admin sets them on the [environment the channel's sessions run on](/docs/claude-tag/admins/customize#configure-the-environment-for-a-scope), and every session in the channel reads them. There is no per-person environment to customize. The values are readable in every session on the environment, so ask an admin to add secrets as connections instead. |
| A personal `settings.json` | Not loaded. |
| A setup script for your workspace | An admin sets a setup script on the [environment the channel's sessions run on](/docs/claude-tag/admins/customize#configure-the-environment-for-a-scope), and what it installs is in place when each session in the channel starts. For setup that belongs to one repository, use `CLAUDE.md` [install steps](/docs/claude-tag/admins/configure-github#install-project-dependencies) instead. |
| Permission prompts | Sessions run in auto mode, where Claude's permission checker reviews each action and can stop it. Instead of you approving actions in the moment, an admin pre-approves routine ones with [auto mode allow rules](/docs/claude-tag/admins/customize#auto-mode-allow-rules). |

To change which services a session can reach, ask an admin to [add a connection](/docs/claude-tag/admins/add-connections). The change applies to every session in the channel.
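
Before you ask, it can help to list the checked-in configuration a session won't use: MCP servers in `.mcp.json` and hooks in `.claude/settings.json`. The script below is a minimal sketch you would run locally. The name `find_unused_config` is hypothetical, and it assumes servers sit under an `mcpServers` key and hooks under a `hooks` key, as in Claude Code's file formats.

```python
import json
from pathlib import Path


def find_unused_config(repo: Path) -> list:
    """Hypothetical helper: list checked-in config that a session won't use."""
    findings = []

    mcp_file = repo / ".mcp.json"
    if mcp_file.is_file():
        # Assumption: servers are keyed by name under "mcpServers".
        servers = json.loads(mcp_file.read_text()).get("mcpServers", {})
        for name in sorted(servers):
            findings.append(f"MCP server {name}: ask an admin for a connection")

    settings_file = repo / ".claude" / "settings.json"
    if settings_file.is_file():
        # Assumption: hooks are keyed by event name under "hooks".
        hooks = json.loads(settings_file.read_text()).get("hooks", {})
        for event in sorted(hooks):
            findings.append(f"{event} hooks: don't run in a session")

    return findings


if __name__ == "__main__":
    # Run from the repository root.
    for finding in find_unused_config(Path(".")):
        print(finding)
```

Each MCP server it reports is a candidate for a channel connection.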

## How Slack threads map to sessions

You start a session by tagging `@Claude` in a thread with a task, and that session gets its own sandbox. The session stays attached to the thread it started in, and each reply there continues it, so there is no `--continue` or `/resume` to run. See [the lifecycle of a request](/docs/claude-tag/concepts/how-it-works#lifecycle-of-a-request) for what happens between replies.

Each thread is its own session with its own sandbox, so run parallel tasks in separate threads the way you would in separate terminal tabs. The sandbox is released after a quiet period, but the conversation stays in the thread. A later reply continues the session for [as long as the session is kept](/docs/claude-tag/concepts/data-lifecycle#how-long-data-is-kept). See [what survives between replies](/docs/claude-tag/concepts/how-it-works#what-survives-between-replies).
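
One way to picture the mapping is a table keyed by thread, where the conversation outlives the sandbox. This is a toy model, not how Claude Tag is built. The class names, thread names, and messages are hypothetical, and it assumes a reply after release gets a new sandbox.

```python
from dataclasses import dataclass, field
from itertools import count
from typing import Optional


@dataclass
class Session:
    """Hypothetical session: the conversation plus its current sandbox, if any."""
    messages: list = field(default_factory=list)
    sandbox_id: Optional[int] = None


class ThreadSessions:
    """Hypothetical registry holding one session per thread."""

    def __init__(self):
        self._sessions = {}
        self._sandbox_ids = count(1)

    def post(self, thread: str, text: str) -> Session:
        # The first message creates the session; later replies reuse it.
        session = self._sessions.setdefault(thread, Session())
        # Assumption: a session with no sandbox gets a new one.
        if session.sandbox_id is None:
            session.sandbox_id = next(self._sandbox_ids)
        session.messages.append(text)
        return session

    def release_sandbox(self, thread: str) -> None:
        # After a quiet period the sandbox goes away but the messages stay.
        self._sessions[thread].sandbox_id = None


threads = ThreadSessions()
first = threads.post("thread-a", "fix the failing test")
other = threads.post("thread-b", "draft the release notes")
threads.release_sandbox("thread-a")
resumed = threads.post("thread-a", "also update the changelog")

print(resumed is first)  # True
print(len(resumed.messages))  # 2
```

The two threads never share a sandbox, which is what makes them suitable for parallel tasks.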

## Whose credentials a session uses

Claude Code acts with your credentials. Which credentials a Claude Tag session uses depends on whether you tag Claude in a channel or in a direct message.

### In a channel

In a channel, Claude acts with credentials of its own: service accounts that [an admin provisions](/docs/claude-tag/concepts/agent-identity#channel-sessions). A pull request comes from the Claude GitHub App rather than from you, and a query against a connected service runs with the channel's credentials no matter who asked. For your own requests in the channel, Claude can also [use the connectors on your claude.ai account](/docs/claude-tag/concepts/personal-connectors) after you allow it.

### In a direct message

A [one-to-one direct message](/docs/claude-tag/concepts/agent-identity#direct-message-channels) runs on your own claude.ai account, with the connectors you added to that account rather than the connections an admin set for the channel. That makes a DM the closest match to a Claude Code session on your own credentials.
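
The channel and direct message rules reduce to a short decision, sketched below. It only restates those rules. The function name, its parameters, and the returned labels are hypothetical and aren't part of any Claude Tag API.

```python
def credential_sources(one_to_one_dm: bool, requester_allowed_connectors: bool = False) -> list:
    """Hypothetical helper: which credentials can serve the requester's task?"""
    if one_to_one_dm:
        # A one-to-one DM runs on the requester's own claude.ai account.
        return ["requester's connectors"]
    # A channel uses the connections an admin set, no matter who asked.
    sources = ["channel connections"]
    if requester_allowed_connectors:
        # Opt-in, and only for the requester's own requests.
        sources.append("requester's connectors")
    return sources


print(credential_sources(one_to_one_dm=False))  # ['channel connections']
```

In a channel, allowing your connectors adds to the channel's connections rather than replacing them.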

## Steer a session in the thread

Where you would interrupt Claude Code and edit a file or reprompt, [reply in the thread](/docs/claude-tag/concepts/how-it-works#reply-in-the-thread-to-steer). Corrections and added constraints land as messages, and Claude folds them into the running task.

### Keep instructions in channel memory

For instructions that should persist beyond one thread, use channel memory: instructions Claude keeps for one channel and reads in every session there. Keep repository conventions in `CLAUDE.md`, and put channel conventions in memory by telling Claude to remember them:

```text
@Claude remember for this channel: reports go out as tables
```

See [What Claude remembers](/docs/claude-tag/users/memory) for how memory is scoped and how to correct it.
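
The difference between the two homes for instructions is scope: memory follows the channel, and `CLAUDE.md` follows the repository. The sketch below models only that split. The function names, channel names, and the `acme/api` repository are hypothetical, and the order of the returned list isn't meant to imply precedence.

```python
from collections import defaultdict
from typing import Optional

# Hypothetical stores: one keyed by channel, one keyed by repository.
channel_memory = defaultdict(list)
claude_md = {"acme/api": ["run the tests before opening a pull request"]}


def remember(channel: str, instruction: str) -> None:
    # Stands in for "@Claude remember for this channel: ..."
    channel_memory[channel].append(instruction)


def instructions_for(channel: str, cloned_repo: Optional[str] = None) -> list:
    # Every session in the channel reads that channel's memory.
    result = list(channel_memory[channel])
    # CLAUDE.md applies only once the repository has been cloned.
    if cloned_repo is not None:
        result += claude_md.get(cloned_repo, [])
    return result


remember("#reports", "reports go out as tables")
print(instructions_for("#reports"))  # ['reports go out as tables']
print(instructions_for("#general"))  # []
```

A convention in `CLAUDE.md` travels to any channel that clones the repository, while a remembered instruction stays with its channel.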

## Claude Tag versus a bot you build on the API

A Slack bot you build on the Claude API is software your team writes and hosts. It calls the API with your key, holds its own Slack tokens, and has the tools and memory you code into it.

Claude Tag is Anthropic's hosted Slack app. It takes care of the parts you would otherwise build:

* **Hosting.** Each thread gets a Claude Code session in a sandbox Anthropic runs, or in the [environment](/docs/claude-tag/concepts/glossary#environment) your organization pins, under an [agent identity](/docs/claude-tag/concepts/agent-identity) of its own.
* **Credentials.** An admin gives Claude [connections](/docs/claude-tag/admins/add-connections) to your tools, and [Agent Proxy](/docs/claude-tag/concepts/agent-identity#agent-proxy) attaches the credentials at the network boundary, outside the sandbox.
* **Customization.** [Custom instructions](/docs/claude-tag/admins/attach-to-scope#add-custom-instructions), [channel memory](/docs/claude-tag/users/memory), and [routines](/docs/claude-tag/users/proactivity) are built in.
* **Governance and billing.** [Access controls](/docs/claude-tag/admins/restrict-access) and spend limits are set in claude.ai admin settings, and usage is [billed to the organization's usage balance](/docs/claude-tag/overview#billing-and-spend-limits).
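
The credentials item is the sharpest contrast with a bot that holds its own keys. The sketch below shows the general pattern of attaching a credential outside the sandbox, and isn't how Agent Proxy is implemented. The function names, the `api.example.com` host, and its bearer token are placeholders. It builds requests but sends nothing.

```python
from urllib.parse import urlsplit
from urllib.request import Request

# Hypothetical connection store, held outside the sandbox.
CONNECTIONS = {"api.example.com": "placeholder-token"}


def build_in_sandbox(url: str) -> Request:
    # Code in the sandbox builds the request with no credential.
    return Request(url)


def attach_at_boundary(request: Request) -> Request:
    host = urlsplit(request.full_url).hostname
    # Copy the request so the sandbox's object never holds the secret.
    outbound = Request(
        request.full_url,
        data=request.data,
        headers=dict(request.header_items()),
        method=request.get_method(),
    )
    outbound.add_header("Authorization", f"Bearer {CONNECTIONS[host]}")
    return outbound


inside = build_in_sandbox("https://api.example.com/items")
outside = attach_at_boundary(inside)
print(inside.has_header("Authorization"))  # False
print(outside.has_header("Authorization"))  # True
```

Because the token is added after the request leaves the sandbox side, code on that side has no secret to read.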

## Related resources

* [How Claude Tag works](/docs/claude-tag/concepts/how-it-works): the session model this page maps your setup onto
* [How agent identity works](/docs/claude-tag/concepts/agent-identity): why a channel uses the agent's access and a one-to-one DM uses yours
* [Claude Tag settings map](/docs/claude-tag/concepts/settings-map): where each setting your organization owns is set
* [Configure GitHub access](/docs/claude-tag/admins/configure-github): what loads from a repository and how installs work in the sandbox