# Glossary
Source: https://claude.com/docs/claude-tag/concepts/glossary

Claude Tag terms defined in one place, including agent identity, bundle, connector, personal connector, scope, Agent Proxy, routine, and session.

## Agent identity

The service accounts Claude acts with: the Claude app in Slack, the Claude GitHub App on code, and the credentials an admin provisions for every other tool. See [How agent identity works](/docs/claude-tag/concepts/agent-identity).

## Agent Proxy

The network layer that injects credentials into Claude's outbound requests. Agent Proxy adds the credential at the network boundary, outside the sandbox, when a request matches the rules an admin set. Anthropic runs Agent Proxy for Anthropic-hosted environments. It's separate from a [self-hosted Agent Proxy](#self-hosted-agent-proxy), which you run in your own network. See [How agent identity works](/docs/claude-tag/concepts/agent-identity#agent-proxy).
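
The following is a minimal sketch of why injecting at the boundary keeps the secret out of the sandbox. The `Request` and `Credential` types, the `inject` function, the bearer-token header, and `api.example.com` are all for illustration, not how Agent Proxy is implemented.

```python
from dataclasses import dataclass, field, replace
from typing import Callable
from urllib.parse import urlsplit


@dataclass(frozen=True)
class Request:
    """Hypothetical outbound request, built inside the sandbox with no secret."""
    url: str
    headers: dict[str, str] = field(default_factory=dict)


@dataclass(frozen=True)
class Credential:
    """Hypothetical credential, held only on the proxy side of the boundary."""
    secret: str
    matches: Callable[[Request], bool]  # stands in for the admin's rule


def inject(request: Request, credential: Credential) -> Request:
    """Return a copy of the request carrying the credential if its rule matches."""
    if credential.matches(request):
        # The sample service expects a bearer token.
        headers = {**request.headers, "Authorization": f"Bearer {credential.secret}"}
        return replace(request, headers=headers)
    return request  # no rule matched, so nothing is attached


credential = Credential(
    "example-key", lambda r: urlsplit(r.url).hostname == "api.example.com"
)
in_sandbox = Request("https://api.example.com/tickets")
outbound = inject(in_sandbox, credential)
```

The sandbox's own object, `in_sandbox`, never gains the header. Only the copy that leaves the proxy carries it.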

## Bundle

A named set of connectors, repositories, [allowed domains](/docs/claude-tag/admins/add-connections#add-a-domain), plugins, and instructions that Claude uses for one kind of work, such as support triage. An Owner or a [Claude Tag admin](#claude-tag-admin) creates bundles on the **Bundles** tab under **Claude's access** at [`claude.ai/admin-settings/claude-tag`](https://claude.ai/admin-settings/claude-tag), then chooses where each one applies: all of Slack, a workspace, or a channel. One bundle can apply in many places, and an Owner can also apply one to every channel whose name matches a pattern. See [Give Claude access](/docs/claude-tag/admins/add-connections).
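
One way to picture where a bundle applies is a check across three kinds of placement: all of Slack, a workspace, or a channel. This is a sketch only: `Placement`, `applies`, and the workspace and channel names are hypothetical, and it leaves out channel name patterns.

```python
from dataclasses import dataclass


@dataclass(frozen=True)
class Placement:
    """Hypothetical record of the places one bundle applies."""
    all_of_slack: bool = False
    workspaces: frozenset[str] = frozenset()
    channels: frozenset[tuple[str, str]] = frozenset()  # (workspace, channel)


def applies(placement: Placement, workspace: str, channel: str) -> bool:
    """True if any one placement covers the given channel."""
    return (
        placement.all_of_slack
        or workspace in placement.workspaces
        or (workspace, channel) in placement.channels
    )


# A hypothetical triage bundle: one named channel.
triage = Placement(
    channels=frozenset({("acme", "oncall")}),
)
```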

## Channel manager

A member of your Claude organization named to set up specific channels. For each channel assigned to them, a channel manager sets the default model, adds repositories their own GitHub account is an admin of, and manages credentials and plugins in the channel's own bundle, without holding the Owner role. See [Delegate channel setup to channel managers](/docs/claude-tag/admins/restrict-access#delegate-channel-setup-to-channel-managers).

## Channel memory

Facts Claude retains while working in a channel, including facts you told it to remember and notes it writes itself. Each channel keeps its own entries. From a public channel Claude can also save workspace notes, which it reads in every channel in the workspace. See [What Claude Tag remembers](/docs/claude-tag/users/memory).
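
A minimal model of that visibility for a single workspace, assuming hypothetical names (`WorkspaceMemory` and its methods) and assuming that a workspace note saved from a private channel is refused:

```python
class WorkspaceMemory:
    """Hypothetical model of what Claude reads in each channel of one workspace."""

    def __init__(self) -> None:
        self._channel_entries: dict[str, list[str]] = {}
        self._workspace_notes: list[str] = []

    def remember(self, channel: str, fact: str) -> None:
        """Store a fact that only this channel reads."""
        self._channel_entries.setdefault(channel, []).append(fact)

    def save_workspace_note(self, note: str, from_public_channel: bool) -> None:
        """Store a note that every channel in the workspace reads."""
        if not from_public_channel:
            # Assumption: private channels can't write workspace notes.
            raise PermissionError("workspace notes come from public channels")
        self._workspace_notes.append(note)

    def read(self, channel: str) -> list[str]:
        """Return the shared notes followed by the channel's own entries."""
        return self._workspace_notes + self._channel_entries.get(channel, [])


memory = WorkspaceMemory()
memory.remember("support", "Escalate billing bugs first")
memory.save_workspace_note("Releases ship on Thursdays", from_public_channel=True)
```

Reading from `support` returns both entries, while any other channel gets only the workspace note.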

## Claude Tag admin

A member of your Claude organization whose custom role includes the **Claude Tag Admin** permission, available on the Enterprise plan. A Claude Tag admin manages [bundles](#bundle), chooses where they apply, and edits workspace and channel settings, without holding the Owner role. A Claude Tag admin whose role also sets **Identity & Access** to **Can manage** can add and remove [channel managers](#channel-manager). See [Delegate Claude Tag administration](/docs/claude-tag/admins/restrict-access#delegate-claude-tag-administration).
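
The two role settings combine roughly as sketched here. `CustomRole`, `capabilities`, and the capability strings are hypothetical names, and the sketch covers custom roles only, not the Owner role.

```python
from dataclasses import dataclass


@dataclass(frozen=True)
class CustomRole:
    """Hypothetical view of the two settings that matter here."""
    claude_tag_admin: bool = False  # the Claude Tag Admin permission
    can_manage_identity_access: bool = False  # Identity & Access set to Can manage


def capabilities(role: CustomRole) -> set[str]:
    """Return the Claude Tag admin capabilities the role grants."""
    if not role.claude_tag_admin:
        return set()
    granted = {"manage_bundles", "place_bundles", "edit_workspace_and_channel_settings"}
    if role.can_manage_identity_access:
        # Managing channel managers needs both settings.
        granted.add("manage_channel_managers")
    return granted
```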

## The earlier Claude in Slack

Claude Tag is the second generation of the Claude app in Slack:

| Aspect | Legacy (the earlier Claude in Slack) | New (Claude Tag) |
| :- | :- | :- |
| Identity | Each user links their own claude.ai account | One agent identity with org-level service credentials |
| Sessions | Spawned per request | One persistent session per thread, shared |
| Memory | None | Per-channel memory, plus workspace notes shared from public channels |
| Proactive work | None | Routines and channel watching |

The earlier generation is retired. A mention in a channel that's still set to **Legacy (disabled)** gets [a notice or no reply](/docs/claude-tag/admins/restrict-access#migrate-from-the-earlier-claude-in-slack). An admin can move the channel off Legacy by opening its page under [**Claude's access > Channels**](https://claude.ai/admin-settings/claude-tag?access=channels) and setting **Claude Tag version** to **New** on its **Advanced** tab. See [Migrate from the earlier Claude in Slack](/docs/claude-tag/admins/migrate-from-earlier).

## Connector

A service Claude Tag reaches with a credential of its own. An Owner or a [Claude Tag admin](#claude-tag-admin) adds connectors on the **Claude's connectors** tab under **Claude's access**. Each connector holds one or more credentials, such as an API key for the service, and those credentials belong to the agent identity rather than to any user. To add a connector and choose where its credentials apply, see [Add a connector](/docs/claude-tag/admins/add-connections#add-a-connection). The [federated access](/docs/claude-tag/admins/federated-access/overview) pages and their console screens use the term **connection** for a gateway, cloud role, or authorization server that Claude reaches with a token instead of a stored key.

A channel session uses the Claude Tag connectors that apply to its channel. Claude can also [use your personal connectors there](/docs/claude-tag/concepts/personal-connectors) for your own tasks, after you allow it. A one-to-one DM uses your own account instead; see [how DMs work in this model](/docs/claude-tag/concepts/agent-identity#direct-message-channels).
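
Those cases can be sketched as a small selection function. The function name, its parameters, and the sample connector names are assumptions made for illustration.

```python
def available_connectors(
    is_direct_message: bool,
    channel_connectors: set[str],
    personal_connectors: set[str],
    personal_allowed: bool = False,
    own_task: bool = False,
) -> set[str]:
    """Hypothetical summary of which connectors a session can use."""
    if is_direct_message:
        # A one-to-one DM uses your own account.
        return set(personal_connectors)
    available = set(channel_connectors)
    if personal_allowed and own_task:
        # In a channel, personal connectors need your approval and your own task.
        available |= personal_connectors
    return available


# Hypothetical sample data.
channel = {"ticket-tracker"}
personal = {"gmail"}
```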

## Environment

The sandboxed compute configuration a session runs in, including its network access setting. Environments you set for channels must be scoped to the organization, not to an individual account.

## Personal connector

A tool you add to your own claude.ai account, like Gmail, Google Drive, or a custom MCP server, listed under [Customize > Connectors](https://claude.ai/customize/connectors). Personal connectors apply in your one-to-one DMs with Claude. Claude can also [use them in a channel](/docs/claude-tag/concepts/personal-connectors) for your own tasks, after you allow it. For the connectors an admin adds for Claude Tag, see [Connector](#connection).

## Plugin

A package of skills that teaches Claude how to use a specific tool or follow a specific process. An Owner or a [Claude Tag admin](#claude-tag-admin) adds a plugin to a bundle, or to all of Slack, a workspace, or a channel directly. Anthropic provides plugins for common tools; you can add your own. See [Attach plugins](/docs/claude-tag/admins/add-connections#attach-plugins).

## Routine

A scheduled or run-once task Claude runs on its own, such as a daily digest or a channel watch. Anyone in a channel can ask Claude to set one up, list what's scheduled, or disable one. Routines run with the channel's access, not the creator's.
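
A minimal sketch of that access rule, in which a run looks up access by channel and never consults the creator. `Routine`, `start_run`, and the sample values are hypothetical.

```python
from dataclasses import dataclass
from typing import Optional


@dataclass
class Routine:
    """Hypothetical routine record."""
    name: str
    channel: str
    creator: str  # recorded, but not used to decide access
    enabled: bool = True


def start_run(
    routine: Routine, channel_access: dict[str, frozenset[str]]
) -> Optional[frozenset[str]]:
    """Return the access this run gets, or None if the routine is disabled."""
    if not routine.enabled:
        return None
    return channel_access[routine.channel]


access = {"support": frozenset({"ticket-tracker"})}
digest = Routine("daily digest", channel="support", creator="alex")
```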

Claude Code has a separate feature, [cloud scheduled tasks](https://code.claude.com/docs/en/routines), formerly named routines. Cloud scheduled tasks run under an individual user's account; Claude Tag routines run under the agent identity.

## Rule

The match conditions Agent Proxy checks against each outbound request. Each credential has a rule that decides which requests it can be attached to. A request that nothing allows (no rule, no domain entry, no [environment](#environment) network access setting) is blocked. See [Agent Proxy](/docs/claude-tag/concepts/agent-identity#agent-proxy).
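
The default-deny logic can be sketched as follows. The `decide` function and the sample values are hypothetical. A request that only a domain entry or the environment allows is forwarded without a credential. The sketch matches on exact hostname only, leaving out wildcards like `*.example.com` and ports.

```python
from typing import Optional
from urllib.parse import urlsplit


def decide(
    url: str,
    rules: dict[str, set[str]],  # hypothetical: credential name -> hosts it covers
    domain_entries: set[str],
    environment_hosts: set[str],  # hypothetical: hosts the network setting allows
) -> tuple[str, Optional[str]]:
    """Return (action, name of the credential to attach)."""
    host = urlsplit(url).hostname
    for credential, hosts in rules.items():
        if host in hosts:
            return "allow", credential
    if host in domain_entries or host in environment_hosts:
        # Allowed, but no credential rule matched, so none is attached.
        return "allow", None
    return "block", None  # nothing allows the request


rules = {"tracker-key": {"api.example.com"}}
domains = {"docs.example.com"}
```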

## Scope

One of three levels Claude's settings can target: all of Slack (the **Slack** page, the organization-wide root), one Slack workspace, or one channel (public or private). Scopes inherit downward, so a channel gets its workspace's settings plus any of its own. In Claude Tag admin settings, all of Slack, each workspace, and each channel have their own pages, which you open from the **Channels** tab under **Claude's access**. An Owner or a [Claude Tag admin](#claude-tag-admin) adds [bundles](#bundle), connectors, plugins, and instructions on those pages. See [Attach the bundle to a scope](/docs/claude-tag/admins/attach-to-scope).
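
Downward inheritance can be modeled as a walk from the channel up to the root, collecting what each level adds. This sketch covers bundles only and treats inheritance as a plain union; `Scope`, `effective_bundles`, and the sample names are hypothetical.

```python
from dataclasses import dataclass
from typing import Optional


@dataclass(frozen=True)
class Scope:
    """Hypothetical scope: all of Slack, a workspace, or a channel."""
    name: str
    bundles: frozenset[str] = frozenset()
    parent: Optional["Scope"] = None  # None marks the organization-wide root


def effective_bundles(scope: Scope) -> set[str]:
    """Collect the scope's own bundles plus those of every scope above it."""
    collected: set[str] = set()
    current: Optional[Scope] = scope
    while current is not None:
        collected |= current.bundles  # assumption: levels add, never override
        current = current.parent
    return collected


slack = Scope("Slack", frozenset({"baseline"}))
workspace = Scope("acme", frozenset({"engineering"}), parent=slack)
channel = Scope("support", frozenset({"triage"}), parent=workspace)
```

The channel ends up with all three bundles, while the workspace doesn't pick up `triage`, because nothing flows upward.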

## Self-hosted Agent Proxy

A proxy you run in your own network to carry the outbound traffic of sessions in a [self-hosted environment](https://code.claude.com/docs/en/self-hosted-environments). It's separate from [Agent Proxy](#agent-proxy), which Anthropic runs for Anthropic-hosted environments. See [What a self-hosted Agent Proxy sends to Anthropic](/docs/claude-tag/concepts/security-and-data#what-a-self-hosted-agent-proxy-sends-to-anthropic) and [Self-hosted Agent Proxy](https://code.claude.com/docs/en/self-hosted-agent-proxy).

## Session

The unit of work behind one conversation. Each Slack thread binds to one persistent session, and anyone in the channel can continue it by replying in the thread. A channel where Claude works at the top level, outside threads, also carries one session for the channel itself, separate from every thread's. See [How Claude Tag works](/docs/claude-tag/concepts/how-it-works) and [Restart a stuck or wrong-context session](/docs/claude-tag/users/commands#restart-a-stuck-or-wrong-context-session).
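
A minimal sketch of that binding keys each session by channel and thread, with an empty thread standing for the channel's top level. `SessionRegistry`, the integer session IDs, and the sample identifiers are assumptions for illustration.

```python
from itertools import count
from typing import Optional


class SessionRegistry:
    """Hypothetical map from a conversation to its persistent session."""

    def __init__(self) -> None:
        self._sessions: dict[tuple[str, Optional[str]], int] = {}
        self._ids = count(1)  # assumption: sequential integer IDs

    def session_for(self, channel: str, thread: Optional[str] = None) -> int:
        """Return the session for a thread, or for the channel if thread is None."""
        key = (channel, thread)  # the sender isn't part of the key
        if key not in self._sessions:
            self._sessions[key] = next(self._ids)
        return self._sessions[key]


registry = SessionRegistry()
first_message = registry.session_for("support", "thread-1")
later_reply = registry.session_for("support", "thread-1")
top_level = registry.session_for("support")
```

Because the key leaves out the sender, a reply from anyone in the channel continues the same session.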

## Related resources

* [How Claude Tag works](/docs/claude-tag/concepts/how-it-works): the scope, channel, and thread model in action
* [How agent identity works](/docs/claude-tag/concepts/agent-identity): how connectors, scopes, and Agent Proxy fit together when Claude runs a task
* [Set up Claude Tag](/docs/claude-tag/admins/setup-overview): where bundles and connectors get set up in Claude Tag admin settings