# How Claude Tag works
Source: https://claude.com/docs/claude-tag/concepts/how-it-works

Each Claude Tag thread in Slack runs a working session in a sandbox. See how progress shows in the thread, how to steer mid-task, what survives between turns, and how memory is scoped.

[Claude Tag](https://claude.com/product/tag) is Claude, working inside your team's Slack channels. An organization Owner gives it its own accounts to the tools your team uses, so it arrives already able to act, and anyone in a channel can tag it into a problem without setting anything up.

When someone tags Claude in at a channel's top level, the channel's own [session](/docs/claude-tag/concepts/glossary#session) picks the message up. A task that needs investigation, tools, or a longer exchange gets a working session in a thread under the message, and that thread binds to its own session from then on. Claude works through the task and posts the result back into the conversation. The work runs in an ephemeral cloud sandbox, not on your local machine.

This page covers:

* [Walk through a session](#walk-through-a-claude-tag-session): an annotated example thread showing one task end to end
* [Starting a session](#start-a-session), [tracking progress](#track-claude%E2%80%99s-progress), and [steering mid-thread](#reply-in-the-thread-to-steer): what to type, what to watch, and who can redirect
* [Team channels and personal DMs](#team-channels-and-personal-dms): which surface to use, and how access differs between them
* [Key concepts](#key-concepts): agent identity, scheduling, and memory defined
* [Lifecycle of a request](#lifecycle-of-a-request): the five-step loop, [the checklist](#how-the-checklist-updates), [per-channel access](#channel-access), [other channels](#what-claude-can-do-in-other-channels), and [scheduled tasks](#one-off-and-scheduled-tasks)
* [Session context and memory](#session-context-and-memory): what Claude reads, what survives idle, and what carries across channels

## Walk through a Claude Tag session

The thread below is one task end to end in Slack: Jordan tags @Claude into `#launch-week` with a question, a colleague steers mid-thread, and the answer lands in the channel.

\# launch-week
19 members



Jordan9:02 AM\@Claude where are we on launch prep? Pull together what's still open from this channel.

![](https://mintcdn.com/claude-ai/5JFKyLlO7sHMMf5J/images/claude-tag/logo/clay-spark.svg?fit=max\&auto=format\&n=5JFKyLlO7sHMMf5J\&q=85\&s=032101c39ca3b1af9f72fc4af8e60d12)

ClaudeAPP9:02 AMOn it. I'll go through this channel's open threads and the launch plan.

Done: Read 14 open threads
Done: Cross-checked the launch plan in Drive
Done: Listed who each item is waiting on
Done: Drafted the status summary



Sam9:06 AMfold in the vendor quotes from last week's thread too

![](https://mintcdn.com/claude-ai/5JFKyLlO7sHMMf5J/images/claude-tag/logo/clay-spark.svg?fit=max\&auto=format\&n=5JFKyLlO7sHMMf5J\&q=85\&s=032101c39ca3b1af9f72fc4af8e60d12)

ClaudeAPP9:08 AMDone. Full status below: eight items closed, three open. The venue contract is the oldest, waiting on legal since the 2nd.

Each of the five moments in that thread shows a piece of how Claude Tag works:

1. **Jordan handed Claude a problem, not a prompt.** Typing `@Claude` in a message that asks for something is what starts a working session.
2. **Claude acknowledged, then went quiet.** The working indicator and the checklist are the progress surface; the silence between 9:02 and 9:06 was the work happening. [How the checklist updates](#how-the-checklist-updates)
3. **Sam steered Claude without `@`-mentioning it again.** Once a session is active in a thread, it belongs to everyone there. [Reply in the thread to steer](#reply-in-the-thread-to-steer)
4. **The work ran somewhere real, with the channel's tools.** Reading fourteen threads happened in a sandbox built for this thread, and the launch plan came through this channel's Drive connection. What a session can reach is set per channel. [Channel access](#channel-access)
5. **The result is in the thread.** The whole channel can see it, use it, and build on it. [What survives between replies](#what-survives-between-replies)

The rest of this page takes each piece apart.

### Start a session

To start a session, type `@Claude` in a Slack message and say what you need in that same message (a question to answer, a task to run, a problem to dig into). Jordan's "`@Claude` where are we on launch prep?" is all it takes, and anyone in the channel can do it.

### Track Claude's progress

After you send your message, a working indicator at the bottom of the thread means Claude picked it up. In a channel thread the indicator carries a **Stop** button; in a DM it reads "is thinking…". What happens next depends on the size of the ask. Questions and one-off requests get a direct reply. A longer task, like Jordan's, gets a checklist instead. [How the checklist updates](#how-the-checklist-updates) explains how the checklist works and how to read it while the task runs.

While a session runs, check in by replying in the same thread. Asking "how's it going?" is enough; Claude reads new replies as it works.

### Reply in the thread to steer

Anyone in the channel, not just the person who started it, can steer a running session by replying in its thread. That is what Sam did in the walkthrough. Without re-mentioning `@Claude` or starting over, he replied in Jordan's thread, and the session folded his instruction into work already in progress. Add context, redirect the approach, or pick up the result later; a colleague's thread is yours to continue.

To stop Claude partway through a reply in a channel thread, select **Stop** on the working indicator at the bottom of the thread. Claude stops what it was doing and keeps the session, so the thread's context isn't lost, then posts a line naming who stopped it. Mention `@Claude` in the thread to have it pick up again or to give it a different instruction. A DM has no **Stop** button.

Editing or deleting an earlier message doesn't steer the session the way a reply does:

* **Editing a message**: Claude receives a note each time you edit, showing what the message said before the edit and what it says now. Both versions become part of the session's transcript, so editing a message doesn't remove the earlier text from what Anthropic stores. An edit doesn't start a new task or re-address Claude, even if you add `@Claude` to it.
* **Deleting a reply**: Claude gets no notification and keeps the version it already read. Deleting the reply in Slack doesn't remove it from the session's transcript.
* **Deleting the thread's first message**: Claude stops working in that thread and the session closes, whether or not the thread has replies. Anything Claude already pushed or posted persists, per [what survives between replies](#what-survives-between-replies), and you start a new thread to pick the task back up. Closing the session archives it rather than deleting it, so its transcript, including the message you deleted, stays with the channel's Claude data until that data is [deleted](/docs/claude-tag/admins/workspaces#revoke-a-pairing).
* **Correcting course**: Claude responds to replies; edits reach it only as notes, and deleting a reply doesn't reach it at all. State the change in a new reply, which is also how you retract a message Claude has already read.
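
These rules can be sketched as a small event handler that shows which actions steer a session and what stays in the transcript. This is a minimal model of the described behavior, not Claude Tag's implementation; the class, method, and event names are hypothetical.

```python
from dataclasses import dataclass, field


@dataclass
class ThreadSession:
    """Hypothetical model of one thread's session; not a Claude Tag API."""

    transcript: list[str] = field(default_factory=list)
    closed: bool = False

    def handle(self, event: str, text: str = "", old: str = "") -> bool:
        """Record a Slack event and return True if it steers the session."""
        if self.closed:
            return False  # a new thread is needed to pick the task back up
        if event == "reply":
            self.transcript.append(text)
            return True
        if event == "edit":
            # Both versions are recorded; an edit never re-addresses Claude.
            self.transcript.append(f"edit note: {old!r} -> {text!r}")
        elif event == "delete_first_message":
            self.closed = True  # archived: the transcript is left intact
        # "delete_reply" sends no notification, so nothing changes.
        return False


session = ThreadSession(["where are we on launch prep?"])
print(session.handle("reply", "fold in the vendor quotes"))  # True
print(session.handle("edit", "@Claude add venues", old="add venues"))  # False
```

In this sketch the transcript only ever grows, which mirrors the point that edits and deletions in Slack don't remove earlier text.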

## Team channels and personal DMs

Where you message Claude determines whose tools and accounts it uses. In a channel, it acts with the connections an organization admin set for that channel, and the work is attributed to its own accounts. In a one-to-one DM, the same engine runs with your own claude.ai connectors, and the work is attributed to you. Pull requests are the exception: the Claude GitHub App authors them even when you ask from a DM.

| Working in… | Access | Attribution | Best for |
| :- | :- | :- | :- |
| A channel | The channel's connections, set by an admin | The agent's own accounts | Shared work the team should see |
| A group DM | The connections an admin set for the workspace and the organization | The agent's own accounts | Shared work among a few people, without a channel |
| A one-to-one DM | Your own claude.ai connectors | You | Personal tasks using your own data |

The Access column is about external systems. A channel session reaches what the channel was granted, and a one-to-one DM session reaches what your own account is connected to.
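
The table can be read as a lookup from where you ask to whose access and attribution apply, with pull requests as an override on attribution. A minimal sketch; the keys, labels, and function name are hypothetical.

```python
# Hypothetical labels that paraphrase the table: (access, attribution).
SURFACES = {
    "channel": ("channel connections", "agent accounts"),
    "group_dm": ("workspace and organization connections", "agent accounts"),
    "one_to_one_dm": ("your claude.ai connectors", "you"),
}


def resolve(surface: str, is_pull_request: bool = False) -> tuple[str, str]:
    """Return (access used, attribution) for a request on this surface."""
    access, attribution = SURFACES[surface]
    if is_pull_request:
        # Pull requests come from the Claude GitHub App, DMs included.
        attribution = "Claude GitHub App"
    return access, attribution


print(resolve("one_to_one_dm"))  # ('your claude.ai connectors', 'you')
```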

The rest of this page focuses on channel sessions, where most of these mechanics apply. For one-to-one DMs, see [direct message channels](/docs/claude-tag/concepts/agent-identity#direct-message-channels). For group DMs, see [Use Claude Tag in a group DM](/docs/claude-tag/users/group-dms). For choosing where to ask, see [pick the right surface](/docs/claude-tag/users/good-habits#pick-the-right-surface).

## How Claude Tag differs from Cowork and Claude Code

Anthropic offers several ways to work with Claude on real tasks; they reach the same kinds of systems but through different mechanisms.

| | Claude Tag | Cowork | Claude Code |
| :- | :- | :- | :- |
| Where | Slack channels | claude.ai chat | Your terminal or IDE |
| Whose access | The team's: service-account credentials an admin sets per channel, plus your [personal connectors](/docs/claude-tag/concepts/personal-connectors) for your own tasks, with your approval | Yours: your personal OAuth connectors | Yours: your local credentials and filesystem |
| Who sees the work | Everyone in the channel | Just you | Just you |
| Best for | Shared work the team should see and steer | Personal research and drafting | Hands-on coding in your own checkout |

Claude Tag connectors authenticate as the agent itself, through service accounts, rather than as any person. Personal connectors apply in a one-to-one Claude Tag DM, which runs on your own claude.ai account. Claude can also [use them in a channel](/docs/claude-tag/concepts/personal-connectors) for your own tasks, after you allow it.

## Key concepts

Three ideas recur across this page and the rest of these docs.

* **Agent identity**: in channels, Claude acts under its own service accounts that an admin provisions, not as the person who asked. What it can reach is set per channel, so everyone in a channel works with the same access. Claude can also [use your personal connectors](/docs/claude-tag/concepts/personal-connectors) there for your own tasks, after you allow it. See [How agent identity works](/docs/claude-tag/concepts/agent-identity).
* **Scheduling and long-running work**: a task can run on a schedule, follow a pull request and act when it changes, or keep going across many turns in one thread. The same channel access applies whether a person or a schedule started it. See [Set up routines](/docs/claude-tag/users/proactivity).
* **Memory**: Claude keeps notes for each channel, and the workspace notes it saves from public channels are read in every channel in the workspace. See [What Claude remembers](/docs/claude-tag/users/memory).

## Lifecycle of a request

Every session, in any channel, follows the same five-step loop.

1. **The session starts.** Someone tags `@Claude` with a task that needs a working session, or a [scheduled routine](/docs/claude-tag/users/proactivity) runs. At a channel's top level, the channel's own session picks the message up and starts the thread's session.
2. **A sandbox builds.** Each thread gets its own isolated working environment.
3. **The working loop runs.** Claude works through the task with the channel's access, editing its checklist in place.
4. **The result lands in the thread.** An answer, a doc, a chart, or a pull request.
5. **A quiet period follows.** The sandbox is released while the thread persists; a new reply rebuilds it and starts the loop again.

![Flow diagram of one session in five numbered steps. Step 1, tag Claude in with an @Claude message carrying a task. Steps 2 and 3 happen inside the sandbox. Step 2, a sandbox builds, one per thread; step 3, the working loop runs through the task's steps using the channel's access. Step 4, Claude posts the result in the thread as an answer, a doc, a chart, or a pull request. Step 5, a dashed quiet period follows, where the sandbox is released while the thread persists. A dashed return arrow from the quiet period back up into the sandbox shows that a new reply rebuilds it and the loop continues.](https://mintcdn.com/claude-ai/5JFKyLlO7sHMMf5J/images/claude-tag/diagrams/session-loop.svg?fit=max\&auto=format\&n=5JFKyLlO7sHMMf5J\&q=85\&s=436dd451c4ab3ab0f0b072f85051e844)

Steps 1 and 2 are [starting a session](#start-a-session): a message tags Claude in, and a sandbox builds for that thread. Step 3, the working loop, is [the checklist](#how-the-checklist-updates) below. Steps 4 and 5, the result and the quiet period that follows, are covered in [What survives between replies](#what-survives-between-replies).
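
The five steps can be sketched as a loop in which the thread's messages persist and the sandbox is rebuilt on demand. This is an illustrative model only; the class and its methods are hypothetical, and uppercasing a string stands in for real work.

```python
from typing import Optional


class Thread:
    """Hypothetical model of the five-step loop for one thread."""

    def __init__(self) -> None:
        self.messages: list[str] = []  # persists across quiet periods
        self.sandbox: Optional[dict[str, str]] = None
        self.builds = 0

    def on_message(self, text: str) -> None:
        self.messages.append(text)  # step 1: a message arrives
        if self.sandbox is None:  # step 2: build a sandbox if none exists
            self.sandbox = {}
            self.builds += 1
        self.sandbox["scratch"] = text.upper()  # step 3: placeholder work
        self.messages.append(f"result: {self.sandbox['scratch']}")  # step 4

    def go_quiet(self) -> None:
        self.sandbox = None  # step 5: release the sandbox, keep the thread


thread = Thread()
thread.on_message("status?")
thread.go_quiet()
thread.on_message("add quotes")
print(thread.builds, len(thread.messages))  # 2 4
```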

Every session runs in an ephemeral sandbox, a real working environment where Claude can read documents, run code, build charts, and open pull requests. Claude clones your GitHub repositories into the sandbox, edits them there, and pushes changes back to GitHub as a branch or pull request. The sandbox runs the same engine that powers Claude Code on the web, Anthropic's agent for writing and running code, which is why the results are working artifacts rather than chat.

Two threads in the same channel are two separate sessions with separate sandboxes; sessions don't share state directly.

When Claude works at a channel's top level, outside threads, the channel also has one session of its own, separate from every thread's. That session reads the channel's top-level messages and handles top-level @-mentions, so context carries across separate top-level asks in the same channel; [What survives between replies](#what-survives-between-replies) covers how long it lives. For a task that needs investigation, tools, or a longer exchange, the channel's session starts a dedicated session in a thread under the message. At the channel's top level, [`!restart`](/docs/claude-tag/users/commands#restart-a-stuck-or-wrong-context-session) replaces the channel's session.
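
One way to picture this routing is a map keyed by channel and thread, where the channel's own session has no thread. A minimal sketch, assuming integer session IDs and a `needs_thread` flag that stands in for Claude's judgment about the task; all names are hypothetical.

```python
import itertools
from typing import Optional


class Router:
    """Hypothetical mapping from (channel, thread) to a session ID."""

    def __init__(self) -> None:
        self._ids = itertools.count(1)
        self._sessions: dict[tuple[str, Optional[str]], int] = {}

    def session_for(self, channel: str, thread: Optional[str] = None) -> int:
        """Return the session bound here; thread=None is the channel's own."""
        key = (channel, thread)
        if key not in self._sessions:
            self._sessions[key] = next(self._ids)
        return self._sessions[key]

    def top_level_mention(self, channel: str, msg: str, needs_thread: bool) -> int:
        channel_session = self.session_for(channel)  # picks the message up
        # Bigger tasks get a dedicated session in a thread under the message.
        return self.session_for(channel, msg) if needs_thread else channel_session

    def restart_channel(self, channel: str) -> None:
        """Top-level !restart: replace only the channel's own session."""
        self._sessions[(channel, None)] = next(self._ids)


router = Router()
print(router.top_level_mention("#launch-week", "m1", needs_thread=False))  # 1
print(router.top_level_mention("#launch-week", "m2", needs_thread=True))  # 2
print(router.top_level_mention("#launch-week", "m3", needs_thread=True))  # 3
```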

Even with nothing connected, every session starts from the same baseline:

* It reads its own thread and the channel's history, including pinned items
* It searches the workspace's content
* It writes and runs code inside the sandbox, which is how it turns a posted CSV into a chart, or a long thread into a doc, without any connectors

### What Claude posts back

Claude posts each session's result in the thread you asked in, choosing the form that fits the work.

| Form | What it is | When you see it |
| :- | :- | :- |
| A reply | An answer, list, or summary as a Slack message | Questions and short results |
| A file or chart | Attached to the thread the way anyone shares a file | Data, images, generated documents |
| A page kept current | Any of the above, edited in place over time | Digests, indexes, standing reports |
| A hosted page | A web page published on claude.ai, linked in the thread | Dashboards, prototypes, reports |

A hosted page stays available after the session ends, and Claude updates it when you ask in the thread. Anyone with access to the channel can open it. [Artifact visibility](/docs/claude-tag/concepts/security-and-data#artifact-visibility) covers the access model.

For code work, the result is usually a draft pull request opened under the Claude GitHub App, with the link posted in the thread.

### How the checklist updates

For a longer task, Claude's first reply is a checklist, a live task list that it edits in place as it goes. Slack does not send notifications when a message is edited, so the thread can look frozen while the list is still moving.

A quiet thread usually means Claude is mid-task, not stuck. Open the thread. Checklist items checked off since you last looked mean the work is moving. In the walkthrough, nothing new arrived in anyone's notifications between 9:02 and 9:06, while the checklist ticked through fourteen threads of reading. If the work hits a wall, Claude usually says so in a reply rather than going silent. When a thread stays silent well past what the task should need, treat it as a stuck session; see [Claude reacted or started thinking, then never replied](/docs/claude-tag/users/troubleshooting#claude-reacted-or-started-thinking-then-never-replied).
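
A short simulation shows why an edited checklist looks quiet from the outside. It assumes, as a simplification, that every new message triggers one notification and that edits trigger none; the class and helper names are hypothetical.

```python
class FakeThread:
    """Hypothetical stand-in for a Slack thread."""

    def __init__(self) -> None:
        self.messages: list[str] = []
        self.notifications = 0

    def post(self, text: str) -> int:
        self.messages.append(text)
        self.notifications += 1  # assumption: each new message notifies once
        return len(self.messages) - 1

    def edit(self, index: int, text: str) -> None:
        self.messages[index] = text  # edits send no notification


def render(steps: list[str], done: int) -> str:
    """Draw the checklist with the first `done` steps checked off."""
    return "\n".join(
        f"[{'x' if i < done else ' '}] {step}" for i, step in enumerate(steps)
    )


steps = ["Read threads", "Check plan", "List owners", "Draft summary"]
thread = FakeThread()
checklist = thread.post(render(steps, 0))
for done in range(1, len(steps) + 1):
    thread.edit(checklist, render(steps, done))  # progress, edited in place
thread.post("Done.")
print(thread.notifications)  # 2
```

Four steps of progress produce no notifications here; only the first reply and the final result do.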

### Channel access

Claude Tag connectors extend a session's reach into your own systems. An organization admin applies access to all of Slack, to one workspace, or to a single channel, either directly or through a [bundle](/docs/claude-tag/concepts/glossary#bundle), so the same request can do more in one channel than in another, and everyone in a given channel works with the same capability.
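
The scoping can be sketched as a function of workspace and channel only. It assumes grants from the three levels combine as a simple union, which this page doesn't spell out; the workspace, connector, and bundle names are hypothetical.

```python
# Hypothetical bundle: a name that expands to several connectors.
BUNDLES = {"eng-bundle": {"GitHub", "Logs"}}

# Hypothetical grants, keyed by scope: all of Slack, a workspace, a channel.
GRANTS = {
    (): {"Drive"},
    ("acme",): {"Calendar"},
    ("acme", "#platform-eng"): {"eng-bundle"},
}


def reach(workspace: str, channel: str) -> set[str]:
    """Connectors a channel session can use. Assumption: scopes are unioned."""
    result: set[str] = set()
    for scope in ((), (workspace,), (workspace, channel)):
        for grant in GRANTS.get(scope, set()):
            result |= BUNDLES.get(grant, {grant})  # expand bundles
    return result


print(sorted(reach("acme", "#gtm-west")))  # ['Calendar', 'Drive']
```

The person asking is not a parameter, which is why everyone in a channel gets the same capability.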

A thread locks in its skills, plugins, and custom instructions when it starts and keeps that set while it runs. Connectors and domain rules are enforced on each request, so a connector or rule that an admin adds mid-thread takes effect in a running thread. Claude doesn't announce a new connector in an existing thread; ask it to use the service by name. A new thread picks up every kind of change, so after a configuration change, start a new top-level thread.
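
The difference amounts to a snapshot taken at thread start versus a live check on each request. A minimal sketch of that distinction; the configuration shape and all names are hypothetical.

```python
import copy

LOCKED_AT_START = ("skills", "plugins", "instructions")


class ThreadConfig:
    """Hypothetical view of channel configuration from inside one thread."""

    def __init__(self, channel_config: dict) -> None:
        self._live = channel_config  # shared reference, sees later changes
        self.locked = {
            key: copy.deepcopy(channel_config[key]) for key in LOCKED_AT_START
        }

    def can_call(self, connector: str) -> bool:
        # Connectors are checked against the current config on each request.
        return connector in self._live["connectors"]


config = {"skills": [], "plugins": [], "instructions": "", "connectors": {"Drive"}}
running = ThreadConfig(config)
config["connectors"].add("GitHub")  # an admin adds a connector mid-thread
config["skills"].append("triage")  # an admin adds a skill mid-thread
print(running.can_call("GitHub"), running.locked["skills"])  # True []
```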

#### How to identify access

Because access is set per channel rather than per person, find out what a session can reach by asking Claude, not by guessing from your own permissions.

* **Ask what Claude can reach.** In any channel, `@Claude what can you access from this channel?` lists its current reach.
* **If Claude cannot reach something, the channel was not granted access.** Another channel may have the access, and an Owner or a [Claude Tag admin](/docs/claude-tag/admins/restrict-access#delegate-claude-tag-administration) of your Claude organization can add it. [How agent identity works](/docs/claude-tag/concepts/agent-identity) covers the model.
* **Personal connectors are separate from Claude Tag connectors.** A connector an admin applies to a channel is separate from a connector on your personal claude.ai account. Your own connectors work in your one-to-one DMs. Claude can also [use them in a channel](/docs/claude-tag/concepts/personal-connectors) for your own tasks, after you allow it.

### What Claude can do in other channels

A session works in the channel or DM where you asked, and it can also reach other public channels that Claude is a member of. For example, ask in `#team-eng` to "post a summary of this thread in #announcements", and Claude posts the summary in `#announcements` as a new top-level message.

Where you ask decides what Claude can do in the other channel:

| Where you ask | Read the other channel | Post, reply, or react there |
| :- | :- | :- |
| A public channel | Yes, unless the channel you ask in includes guests | Yes |
| A private channel | Yes, unless the channel you ask in includes guests | No |
| A group DM | Yes, unless the group DM includes guests | No |
| A one-to-one DM with Claude | Yes | New top-level posts only, each after you select **Approve and post** |

* **Attribution line**: every message Claude posts outside the conversation you asked from carries a line under it that names where it came from. When you ask in a thread, the line links back to that thread and names whoever last addressed Claude there, as in "Sent by Claude in #team-eng on behalf of @jordan". When you ask in a DM, the line names the person who approved the post, as in "Sent by Claude, approved by @jordan".
* **Replies**: when you ask from a channel, Claude follows the thread it posted into, so replies there reach the session you asked in. Claude reads them and responds in the conversation where you asked, not in the other thread. Replies don't reach it while the conversation where you asked includes guests or is shared with another organization. When you ask from a one-to-one DM, replies under the post don't reach your DM; reply in the DM to follow up.
* **Following a channel or thread**: ask Claude to watch another public channel or a thread in one, for example `@Claude follow #incidents and tell me here if anything mentions billing`. Claude must be a member of that channel. Claude reads new messages there and acts in the conversation where you asked, without posting in the followed channel. It doesn't receive them while the conversation where you asked includes guests or is shared with another organization. Ask Claude to stop following when it no longer matters. A follow you set up from a thread ends once that thread goes 7 days without a new message.
* **Which channels Claude can post into**: a public channel in the same Slack workspace that Claude is already a member of. Claude can't post into a Slack Connect channel or a [channel shared across workspaces](/docs/claude-tag/admins/restrict-access#channels-shared-across-workspaces-in-your-enterprise-grid), wherever you ask from.
* **If Claude isn't a member of the target channel**: when you ask from a channel, add Claude by sending `/invite @Claude` from inside the target channel. When you ask from a DM, approving the post adds Claude to the target channel.
* **Channels with guests**: Claude can post into a [channel that includes guests](/docs/claude-tag/admins/restrict-access#restrict-guest-channels) only when the **How should Claude work in channels with guests** setting covering that channel is **Full access**.
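
The table and the posting rules above combine into two checks, one for reading and one for posting. This sketch is one reading of those rules, not Claude Tag's permission code; the field names, origin labels, and functions are hypothetical.

```python
from dataclasses import dataclass


@dataclass(frozen=True)
class Target:
    """Hypothetical description of the other channel."""

    public: bool = True
    same_workspace: bool = True
    shared: bool = False  # Slack Connect or shared across workspaces
    claude_is_member: bool = True
    has_guests: bool = False
    guest_full_access: bool = False  # guest setting is "Full access"


def can_read(origin: str, origin_has_guests: bool, target: Target) -> bool:
    if not (target.public and target.claude_is_member):
        return False
    return origin == "dm" or not origin_has_guests


def can_post(origin: str, target: Target, approved: bool = False,
             top_level: bool = True) -> bool:
    if not target.public or not target.same_workspace or target.shared:
        return False
    if target.has_guests and not target.guest_full_access:
        return False
    if origin == "public":
        return target.claude_is_member  # otherwise send /invite @Claude there
    if origin == "dm":
        # Approving the post also adds Claude to the target channel.
        return approved and top_level
    return False  # private channels and group DMs can't post elsewhere


print(can_post("public", Target()), can_post("private", Target()))  # True False
```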

### One-off and scheduled tasks

A session starts the same way whether a person triggers it or a schedule does. A tagged task runs in its thread's session, and the sandbox is released once the work finishes. A routine runs the same loop on a schedule, a channel watch, or a repository event, with the channel's connections, so a recurring digest or watcher gets the same access a typed request would. See [set up routines](/docs/claude-tag/users/proactivity).
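
Put as code, the trigger is recorded but access is looked up from the channel alone. A minimal sketch with hypothetical trigger labels, connections, and function name.

```python
# Hypothetical channel connections set by an admin.
CONNECTIONS = {"#launch-week": frozenset({"Drive"})}
TRIGGERS = ("mention", "schedule", "channel_watch", "repository_event")


def start_session(trigger: str, channel: str) -> dict:
    """Start a session; access depends on the channel, never the trigger."""
    if trigger not in TRIGGERS:
        raise ValueError(f"unknown trigger: {trigger}")
    return {"trigger": trigger, "access": CONNECTIONS[channel]}


# Every trigger yields the same access, so the set has a single entry.
accesses = {start_session(t, "#launch-week")["access"] for t in TRIGGERS}
print(len(accesses))  # 1
```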

## Session context and memory

Every session runs the same lifecycle; what varies by place and thread is [what it can see](#conversation-context), [what survives idle](#what-survives-between-replies), and [what it remembers](#channel-and-workspace-memory).

### Conversation context

A session reads its own thread and its channel. Mentioning `@Claude` partway into an existing thread gives it a window of the thread's messages, not the whole thread, with other bots' replies filtered out. In long threads, restate anything critical.

Claude works in channels it has been added to, but workspace search (the same search any Slack user has) can still find messages by keyword in public channels it's not a member of. Workspace search is unavailable in [channels that include guests](/docs/claude-tag/admins/restrict-access#restrict-guest-channels), and an admin can [limit search to channels Claude is in](/docs/claude-tag/admins/restrict-access#limit-which-channels-claude-can-search). Claude can therefore find messages in more places than it can act; to have it participate in a channel directly, invite it with `/invite @Claude`.
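
The gap between searching and acting can be sketched as two sets. This model covers public channels only, and the channel lists, flags, and function name are hypothetical.

```python
PUBLIC = {"#team-eng", "#announcements", "#incidents"}  # hypothetical
MEMBER_OF = {"#team-eng"}  # channels Claude was invited to and can act in


def searchable(asking_channel_has_guests: bool, limit_to_members: bool) -> set[str]:
    """Public channels that keyword search can reach from this session."""
    if asking_channel_has_guests:
        return set()  # workspace search is unavailable here
    return PUBLIC & MEMBER_OF if limit_to_members else set(PUBLIC)


# Channels Claude can search but not act in until someone invites it.
print(sorted(searchable(False, False) - MEMBER_OF))  # ['#announcements', '#incidents']
```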

### What survives between replies

A thread is durable, but the sandbox behind it is not. Durable means the thread stays in Slack, and everything Claude read and said in it is kept in the session's transcript on Anthropic's side, so the session can pick up where it left off whenever someone replies, for [as long as the session is kept](/docs/claude-tag/concepts/data-lifecycle#how-long-data-is-kept). Deleting messages or the thread in Slack doesn't remove them from that transcript.

The sandbox is the computer where Claude runs commands and keeps working files for a task. A few minutes after a session finishes its turn, its sandbox is released, and the same session resumes in a fresh one when the next message arrives.

A thread's session keeps resuming this way for as long as people use the thread. Claude replaces it with a new session in these cases:

| When | What Claude does |
| :- | :- |
| Someone sends [`@Claude !restart`](/docs/claude-tag/users/commands#restart-a-stuck-or-wrong-context-session) | Archives the session right away and starts a fresh one that rereads the thread |
| The session [gets stuck and fails](/docs/claude-tag/users/troubleshooting#claude-reacted-or-started-thinking-then-never-replied) | Starts the replacement when the next message arrives in the thread |
| The session is [deleted](/docs/claude-tag/concepts/data-lifecycle#delete-data-or-request-deletion), for example by a retention policy or through the Compliance API | Starts a new session when someone mentions Claude in the thread |
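
The three cases differ in which message triggers the replacement. A minimal sketch of that decision, with hypothetical state labels and a plain substring check standing in for mention detection.

```python
def session_for_message(state: str, message: str) -> str:
    """Return which session handles a thread message: same, new, or none.

    `state` is a hypothetical label: "ok", "failed", or "deleted".
    """
    if message.strip() == "@Claude !restart":
        return "new"  # the old session is archived right away
    if state == "failed":
        return "new"  # any next message starts the replacement
    if state == "deleted":
        # Simplified mention check: only a mention starts a new session.
        return "new" if "@Claude" in message else "none"
    return "same"  # resume, in a fresh sandbox if the old one was released


print(session_for_message("deleted", "any update?"))  # none
```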

![Timeline with two lanes. The Slack thread lane is one continuous bar that persists from the moment a task starts. The sandbox lane below it is segmented, built when the task starts, released while the thread goes quiet, and rebuilt fresh when someone replies.](https://mintcdn.com/claude-ai/5JFKyLlO7sHMMf5J/images/claude-tag/diagrams/session-lifecycle.svg?fit=max\&auto=format\&n=5JFKyLlO7sHMMf5J\&q=85\&s=9a56231787b03f179e8d552d887778fc)

| What | Survives idle periods |
| :- | :- |
| The conversation and its context | Yes, for [as long as the session is kept](/docs/claude-tag/concepts/data-lifecycle#how-long-data-is-kept) |
| Channel memory | Yes |
| Work pushed, posted, or opened as a PR | Yes, in the external system |
| Files that exist only in the sandbox | No. Claude recreates them if asked. |

For long tasks, ask Claude to push branches and post drafts as it goes, so deliverables are saved somewhere durable while the work is still running. See [Good habits](/docs/claude-tag/users/good-habits#give-every-task-a-definition-of-done).
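
A toy comparison shows what pushing along the way buys when a task stops early and its sandbox is later released. The step names, the `remote` dictionary standing in for an external system such as GitHub, and the function are all hypothetical.

```python
from typing import Optional


def run_task(steps: list[str], push_each_step: bool,
             stop_after: Optional[int] = None) -> dict[str, str]:
    """Return what exists in the external system once the sandbox is gone."""
    sandbox: dict[str, str] = {}
    remote: dict[str, str] = {}  # hypothetical durable store
    for done, step in enumerate(steps, start=1):
        sandbox[step] = f"output of {step}"
        if push_each_step:
            remote[step] = sandbox[step]
        if done == stop_after:
            break  # the task stopped before its final push
    else:
        remote.update(sandbox)  # the task finished, so everything is pushed
    sandbox.clear()  # released: sandbox-only files don't survive
    return remote


steps = ["analysis", "draft", "final"]
print(sorted(run_task(steps, True, stop_after=2)))  # ['analysis', 'draft']
print(sorted(run_task(steps, False, stop_after=2)))  # []
```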

A running thread isn't told about configuration changes an admin makes after it started, such as a new connection, plugin, skill, repository grant, or custom instruction. A new connector still works there if you ask for it by name, as [Channel access](#channel-access) describes. A new thread starts from the scope's current configuration, so after changing a scope, start a fresh thread to see every change.

The channel's own session, the one that handles top-level messages outside any thread, lives longer than a thread's. Claude replaces it with a fresh one after about an hour with no activity in the channel or its threads, or when the channel's configuration has changed since the session started. Claude also replaces a session once it's about a day old, but waits until the channel and the threads it's working in have gone quiet. These times are approximate and can change. Channel memory and the channel's history are unaffected, so the only visible effect is that Claude no longer carries what the previous session had been working on.
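
Those conditions can be written as one predicate. The exact thresholds are assumptions based on the approximate times above, and `quiet` is a hypothetical flag because this page doesn't define how long "quiet" lasts.

```python
from datetime import timedelta

IDLE_LIMIT = timedelta(hours=1)  # assumption: "about an hour"
MAX_AGE = timedelta(days=1)  # assumption: "about a day"


def should_replace(idle: timedelta, age: timedelta,
                   config_changed: bool, quiet: bool) -> bool:
    """Hypothetical check for replacing the channel's own session."""
    if config_changed or idle >= IDLE_LIMIT:
        return True
    # An old session is replaced only once current activity has gone quiet.
    return age >= MAX_AGE and quiet


busy = should_replace(timedelta(minutes=2), timedelta(hours=30), False, quiet=False)
print(busy)  # False
```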

If Claude hasn't posted in a channel for a while, it may [stop reading new messages there](/docs/claude-tag/users/when-claude-responds#when-claude-stops-reading-a-channel), except in threads it's already part of. To get its attention again, mention `@Claude`. This only applies to channels set to **Respond automatically** that aren't [attached to on-call](/docs/claude-tag/admins/setup-oncall).

### Channel and workspace memory

Memory follows places the same way access does, and it accumulates for the team rather than for any individual.

Each channel, public or private, has its own notes, which Claude reads while working in that channel. From a public channel Claude can also save workspace notes, such as organization-wide conventions, and it reads those in every channel in the workspace.

A private channel reads the workspace notes but can't add to them. Everything Claude saves there goes to that channel's own notes.
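
The read and write rules can be sketched as two stores: one list of workspace notes and one list per channel. This is a model of the scoping only, not how Claude Tag stores memory; the class, methods, private channel name, and notes are hypothetical.

```python
from collections import defaultdict


class WorkspaceMemory:
    """Hypothetical model of channel notes and workspace notes."""

    def __init__(self) -> None:
        self.workspace: list[str] = []
        self.channels: defaultdict[str, list[str]] = defaultdict(list)

    def save(self, channel: str, note: str, public: bool,
             workspace_wide: bool = False) -> None:
        if workspace_wide and public:
            self.workspace.append(note)  # only public channels can add here
        else:
            self.channels[channel].append(note)  # stays with this channel

    def read(self, channel: str) -> list[str]:
        # Every channel sees the workspace notes plus its own.
        return self.workspace + self.channels[channel]


memory = WorkspaceMemory()
memory.save("#team-eng", "use ISO dates", public=True, workspace_wide=True)
memory.save("#private-ops", "offer pending", public=False, workspace_wide=True)
print(memory.read("#team-eng"))  # ['use ISO dates']
print(memory.read("#private-ops"))  # ['use ISO dates', 'offer pending']
```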

To see what a channel's memory holds, ask `@Claude what do you remember about this channel?` in that channel. Anyone in the channel can correct or remove entries. [What Claude Tag remembers](/docs/claude-tag/users/memory) covers reading, correcting, and adding to memory.

The whole model so far fits in one picture, with access set at the scope, memory kept per channel, work in progress per thread, and one-to-one DMs outside all of it.

![Diagram showing three nested levels. A scope container holds two channels, #platform-eng and #gtm-west, and each channel holds its own threads, like 'fix checkout latency' or 'pull deal state'. The private channel is marked with a lock. Callouts mark what lives at each level (identity and access at the scope, memory at the channel plus workspace notes shared from public channels, and work in progress at the thread). A DM with Claude sits below, outside every scope, and runs on your own account.](https://mintcdn.com/claude-ai/ZNX07pWnPReWiLwB/images/claude-tag/diagrams/three-levels.svg?fit=max\&auto=format\&n=ZNX07pWnPReWiLwB\&q=85\&s=78dfe70e5cf12007485d19baf47b803b)

One-to-one DMs are outside this picture; they run on your own account, as covered in [Team channels and personal DMs](#team-channels-and-personal-dms). An Owner can turn off DMs for the whole organization; see [Allow or disable direct messages](/docs/claude-tag/admins/restrict-access#allow-or-disable-direct-messages).

## What admins can see of your conversations with Claude

No page in Slack or in your organization's Claude Tag admin settings shows admins the individual messages people send Claude.

* **Analytics:** the [analytics page](https://claude.ai/analytics/claude-tag) reports spend by channel and by kind of work
* **Activity page:** the [**Activity** page](/docs/claude-tag/admins/audit) in Claude Tag admin settings, available to Owners, lists scheduled work, memory files, and network events
* **Slack threads:** everyone in a channel can read the threads where Claude works, admins included
* **Session transcripts:** Anthropic keeps a [transcript of each session](/docs/claude-tag/concepts/data-lifecycle#what-anthropic-stores). On the Enterprise plan with the [Compliance API](https://platform.claude.com/docs/en/api/compliance) enabled, your organization can read session transcripts through that API. See [Delete data or request deletion](/docs/claude-tag/concepts/data-lifecycle#delete-data-or-request-deletion) for what the Compliance API can and can't do with Claude Tag sessions.

## Related resources

* [Getting started](/docs/claude-tag/users/getting-started): hand Claude your first task
* [How agent identity works](/docs/claude-tag/concepts/agent-identity): why an admin sets access per channel, and how credentials reach your tools
* [Good habits](/docs/claude-tag/users/good-habits): write tasks that survive the sandbox lifecycle