# Security and data handling
Source: https://claude.com/docs/claude-tag/concepts/security-and-data

How Claude Tag attaches credentials outside the sandbox, limits where a channel session's requests can go, and controls who can see artifacts and invoke Claude.

In channels, Claude acts under its own service accounts. By default it can read and post in Slack channels it's been added to and search public channels by keyword; it has no access to your external systems until an Owner or a [Claude Tag admin](/docs/claude-tag/admins/restrict-access#delegate-claude-tag-administration) adds Claude Tag connectors. An admin chooses where each connector applies, from every channel down to one, and the actions Claude takes in connected tools are attributable to its own service accounts.

Every channel request, whether a person typed it or a schedule triggered it, follows the same path: it runs in an isolated sandbox, and the credentials you provision aren't placed in that sandbox. In an Anthropic-hosted environment, requests leave that sandbox through Agent Proxy, or through a separate GitHub proxy for [GitHub API requests and git operations](#network-egress), and reach your systems under the agent's own accounts. For pages Claude opens with its built-in fetch tool, see [Web search vs. network requests](/docs/claude-tag/concepts/agent-identity#web-search-vs-network-requests).

Sessions in a [self-hosted environment](https://code.claude.com/docs/en/self-hosted-environments) run on runners inside your network. In those sessions, Claude can use the connectors an admin adds, but only through a [self-hosted Agent Proxy](#what-a-self-hosted-agent-proxy-sends-to-anthropic). [Federated connections](/docs/claude-tag/admins/federated-access/limits#where-federated-connections-work) need an Anthropic-hosted environment.

One-to-one DMs from members who have connected a Claude account run on the member's own claude.ai account instead and are covered separately on [How agent identity works](/docs/claude-tag/concepts/agent-identity#direct-message-channels). For DMs from members who haven't, see [Direct messages from members without a Claude account](/docs/claude-tag/admins/restrict-access#access-in-a-direct-message-from-a-member-without-a-claude-account).

## How a request travels

Each Slack thread runs in its own sandbox. In an Anthropic-hosted environment, each outbound call from that sandbox, other than a [GitHub API request or a git operation](#network-egress), passes through the same checkpoints.

![Diagram showing the request path across three zones, labeled your Slack workspace, Anthropic's infrastructure, and your systems. A task mentioned in the Slack workspace runs in a session sandbox in the middle zone, one sandbox per thread, holding no stored credentials. Outbound requests pass to Agent Proxy, which injects the credential drawn from the credential store; a request that no rule, domain entry, or environment network access setting allows is blocked. Credentialed requests reach your systems, like an issue tracker, a data warehouse, monitoring, or any HTTP API. A dashed return path shows results posting back in the thread, as Claude.](https://mintcdn.com/claude-ai/y3Hxae32FdEU67_n/images/claude-tag/diagrams/request-path.svg?fit=max\&auto=format\&n=y3Hxae32FdEU67_n\&q=85\&s=0cf396f807a5bc0ed4aec73a9feb5d06)

| Checkpoint | The guarantee |
| :- | :- |
| The sandbox | Credentials you provision aren't placed in it |
| Agent Proxy | Injects credentials from the credential store at request time, and blocks a request that no [credential's allowed websites](/docs/claude-tag/admins/add-connections#set-allowed-websites), [allowed domain](/docs/claude-tag/admins/add-connections#allow-a-host-without-a-credential), or [environment network access level](/docs/claude-tag/admins/add-connections#broad-web-access-through-the-environment) allows; GitHub API requests and git operations go through the separate [GitHub proxy](#network-egress) instead |
| Your systems | See the agent's own accounts, so its actions there are attributable |

### Compute and the sandbox

Sessions run in ephemeral sandboxes, the same infrastructure that runs [Claude Code on the web](https://code.claude.com/docs/en/web-quickstart). Each Slack thread gets its own sandbox.

When a thread goes quiet, its sandbox is released; replying in the thread builds a fresh one. Across that release and rebuild:

* **Persists:** The thread, its visible work, and anything pushed to a branch, opened as a pull request, or posted into Slack.
* **Does not persist:** Files that existed only inside the sandbox. To keep generated files, ask Claude to push them to a branch or post them in the thread.

> [!WARNING]
>
> In a [self-hosted environment](https://code.claude.com/docs/en/self-hosted-environments), give each session its own container. Sessions that share a container or a disk can read and change each other's local copies of transcripts and memory, including memory from private channels and [group DMs](/docs/claude-tag/users/group-dms). See [Create the environment and choose it on a scope](/docs/claude-tag/admins/customize#create-the-environment-and-choose-it-on-a-scope) for the runner settings.

Claude Tag retains channel memory and session transcripts, so it isn't available to organizations with Zero Data Retention (ZDR) enabled. It also isn't available to organizations with a customer-managed encryption key (CMEK) policy, or to organizations that have the [HIPAA configuration applied to Claude Code (local mode) and Cowork (local mode)](/docs/claude-tag/admins/healthcare#plan-and-organization-requirements).

### Credential storage

Credentials you provision are kept in a separate credential store, not in the proxy itself. When an outbound request matches a rule, [Agent Proxy](/docs/claude-tag/concepts/agent-identity#agent-proxy), the network layer between the sandbox and any external host, retrieves the credential from that store and injects it at the boundary, outside the sandbox.

This means:

* **A saved credential is not displayed again.** The setup screens are write-only.
* **In an Anthropic-hosted environment, the credential travels only to the hosts you named** when you added it. For sessions behind a self-hosted Agent Proxy, see [Credentials with a self-hosted Agent Proxy](#credentials-with-a-self-hosted-agent-proxy).
* **You can narrow the credential further**, to one host, one path prefix, or read-only methods; see [Restrict by path or method](/docs/claude-tag/admins/add-connections#restrict-by-path-or-method).
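
A minimal sketch of injection at the boundary, assuming a simple rule made of hosts, a path prefix, and methods. The `Rule`, `Request`, and `inject` names, the in-memory store, the bearer header format, and the example host are all hypothetical, not Agent Proxy's real interface.

```python
from dataclasses import dataclass, field, replace
from typing import Optional

# Hypothetical credential store; it lives outside the sandbox.
CREDENTIAL_STORE = {"tracker": "s3cr3t-token"}


@dataclass(frozen=True)
class Rule:
    """Hypothetical rule that ties a credential to where it may travel."""
    credential_id: str
    hosts: frozenset
    path_prefix: str = "/"
    methods: Optional[frozenset] = None  # None means any method


@dataclass(frozen=True)
class Request:
    method: str
    host: str
    path: str
    headers: dict = field(default_factory=dict)


def inject(request: Request, rules: list) -> Request:
    """Return the request to send onward, credentialed only on a rule match."""
    for rule in rules:
        if (request.host in rule.hosts
                and request.path.startswith(rule.path_prefix)
                and (rule.methods is None or request.method in rule.methods)):
            secret = CREDENTIAL_STORE[rule.credential_id]
            # Assumption: a bearer header. A copy is built, so the
            # sandbox's own request object never holds the secret.
            headers = {**request.headers, "Authorization": f"Bearer {secret}"}
            return replace(request, headers=headers)
    return request  # no match: no credential is attached


read_only = Rule("tracker", frozenset({"tracker.example.com"}),
                 "/api/issues/", frozenset({"GET"}))
original = Request("GET", "tracker.example.com", "/api/issues/42")
print("Authorization" in inject(original, [read_only]).headers)  # True
print("Authorization" in original.headers)                       # False
```

In this sketch, whether an unmatched request may leave at all is a separate egress decision.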

### Network egress

In an Anthropic-hosted environment, outbound traffic from a channel session's sandbox is default-deny, apart from its GitHub API requests and git operations. Requests go only to hosts that one of three allow layers covers:

* A [credential's allowed websites](/docs/claude-tag/admins/connections/custom#fill-out-the-custom-tool-form).
* The [allowed domains](/docs/claude-tag/admins/add-connections#allow-a-host-without-a-credential) that apply to the channel.
* The network access setting of the [environment](/docs/claude-tag/concepts/glossary#environment) the scope's sessions run on.

A new environment's default level, **Limited access**, already covers a [documented set of package registries and developer hosts](https://code.claude.com/docs/en/cloud-environments#default-allowed-domains). See [Agent Proxy](/docs/claude-tag/concepts/agent-identity#agent-proxy) for what happens to a request under each layer.

![Flow diagram across two zones, labeled Anthropic's infrastructure and your systems. In the first zone, a session sandbox that holds no stored credentials sends every outbound request to Agent Proxy, which matches it against admin rules. Three outcomes branch toward your systems: on a rule match, the credential is attached at the boundary and the request proceeds; on an allowlist-only match, from an allowed domain or the environment's network access setting, the request is sent without credentials; on no match, the request is blocked entirely (the default-deny outcome) and the host is unreachable.](https://mintcdn.com/claude-ai/f29MqpCRlPctgTn5/images/claude-tag/diagrams/proxy-decision.svg?fit=max\&auto=format\&n=f29MqpCRlPctgTn5\&q=85\&s=f87bc9ca2d2de09e4feda0a60695e9bd)

Because requests to any other host are blocked, data leaves an Anthropic-hosted sandbox only to hosts an allow layer covers and to GitHub through the GitHub proxy. An admin sets the allowed websites on each credential, the allowed domains, and the environment's network access level. That level defaults to **Limited access** and is set from the **Cloud environments** page in [admin settings](https://claude.ai/admin-settings). See [Set allowed websites](/docs/claude-tag/admins/add-connections#set-allowed-websites) and [Allow a host without a credential](/docs/claude-tag/admins/add-connections#allow-a-host-without-a-credential).
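
The three outcomes in the diagram can be sketched as one default-deny check. This treats each layer as the set of hosts it covers; the `decide` function, the `Outcome` names, and the example hosts are hypothetical.

```python
from enum import Enum


class Outcome(Enum):
    WITH_CREDENTIAL = "credential attached at the boundary"
    WITHOUT_CREDENTIAL = "sent without credentials"
    BLOCKED = "blocked"


def decide(host: str, credential_hosts: set, allowed_domains: set,
           environment_hosts: set) -> Outcome:
    """Hypothetical egress check."""
    if host in credential_hosts:
        return Outcome.WITH_CREDENTIAL      # rule match
    if host in allowed_domains or host in environment_hosts:
        return Outcome.WITHOUT_CREDENTIAL   # allowlist-only match
    return Outcome.BLOCKED                  # default deny


# Hypothetical hosts for each layer.
layers = ({"tracker.example.com"}, {"docs.example.com"}, {"registry.example.com"})
print(decide("tracker.example.com", *layers).name)  # WITH_CREDENTIAL
print(decide("unknown.example.net", *layers).name)  # BLOCKED
```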

> [!NOTE]
>
> For which settings apply to pages Claude opens with its built-in fetch tool, see [Web search vs. network requests](/docs/claude-tag/concepts/agent-identity#web-search-vs-network-requests).

To allow all egress, add `*` as an allowed domain. The entry admits requests to any host on the ports it lists, still without credentials. In an Anthropic-hosted environment, private and internal network addresses and cloud metadata endpoints remain blocked. A [self-hosted Agent Proxy](https://code.claude.com/docs/en/self-hosted-agent-proxy-reference#cloud-services-and-refused-address-ranges) refuses session requests to link-local and known cloud metadata addresses, but it does connect to private address ranges. See [Allow all hosts](/docs/claude-tag/admins/add-connections#allow-all-hosts).
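
A rough sketch of how the two kinds of proxy differ under a `*` entry. The `wildcard_admits` function is hypothetical, the metadata set is a partial example rather than either proxy's real list, and Python's `is_global` stands in for "not private or internal".

```python
import ipaddress

# Partial, illustrative set of cloud metadata addresses.
METADATA = {
    ipaddress.ip_address("169.254.169.254"),
    ipaddress.ip_address("fd00:ec2::254"),
}


def wildcard_admits(address: str, port: int, listed_ports: set,
                    self_hosted: bool) -> bool:
    """Hypothetical check for a `*` entry against an address."""
    if port not in listed_ports:
        return False  # the entry covers only the ports it lists
    ip = ipaddress.ip_address(address)
    if ip.is_link_local or ip in METADATA:
        return False  # refused in both kinds of environment
    if self_hosted:
        return True   # private ranges stay reachable from your network
    return ip.is_global  # Anthropic-hosted: private and internal blocked


print(wildcard_admits("10.0.0.5", 443, {443}, self_hosted=False))  # False
print(wildcard_admits("10.0.0.5", 443, {443}, self_hosted=True))   # True
```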

In an Anthropic-hosted environment, a channel session's GitHub API requests and git operations go through a dedicated GitHub proxy, which keeps the GitHub credential outside the sandbox. The allow layers (a credential's allowed websites, an allowed domain, and the environment's network access setting) don't govern this traffic. Instead, GitHub API requests, source archive downloads, and anything in a private repository are limited to the repositories an admin granted to the channel, and the GitHub proxy refuses them for a repository the session doesn't have. Git may still be able to clone, without a credential, public repositories that an admin didn't grant. See [How granted repositories reach a session](/docs/claude-tag/admins/configure-github#how-granted-repositories-reach-a-session) for how a granted repository becomes one Claude can use, and [GitHub proxy](https://code.claude.com/docs/en/cloud-environments#github-proxy) in the Claude Code docs for the push and GraphQL restrictions it also applies.
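
A minimal sketch of that repository check, leaving out the push and GraphQL restrictions. The `github_outcome` function, the operation labels, and the repository names are hypothetical.

```python
def github_outcome(operation: str, repo: str, is_private: bool,
                   session_repos: set) -> str:
    """Hypothetical GitHub proxy check for 'api', 'archive', or 'clone'."""
    if repo in session_repos:
        return "allowed"  # the credential stays outside the sandbox
    if operation == "clone" and not is_private:
        return "may succeed without a credential"
    return "refused"  # API calls, archives, and private repositories


granted = {"acme/billing"}  # hypothetical granted repository
print(github_outcome("api", "acme/billing", True, granted))   # allowed
print(github_outcome("api", "other/public", False, granted))  # refused
```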

### Service accounts

In channels, Claude acts under service credentials of its own, not under the account of the person who tagged it. The Slack surface is the Claude app, code work goes through the Claude GitHub App, and every other connected tool uses a service account whose credential a [connector](/docs/claude-tag/concepts/glossary#connection) holds. See [How agent identity works](/docs/claude-tag/concepts/agent-identity) for the full model.

A connector's credential belongs to that agent identity and is shared by everyone in the channels where it applies. Anyone in one of those channels can ask Claude to act with the credential, so whatever the connected account can read or write is available to every member of those channels. Connect a dedicated identity you control for each service, such as a `claude@yourcompany.example.com` seat or a native service account, rather than a personal login. A dedicated account keeps the agent's actions separately auditable in each tool's logs and lets you revoke its access without affecting a person; see [Create a dedicated account per service](/docs/claude-tag/admins/add-connections#create-a-dedicated-account-per-service).

One-to-one DMs with `@Claude` from a member who has connected a Claude account run on that member's own claude.ai account instead, with that member's personal connectors. Work there is attributed to the member, except for pull requests, which the Claude GitHub App authors from DMs as well. For DMs from members who haven't connected an account, see [Direct messages from members without a Claude account](/docs/claude-tag/admins/restrict-access#access-in-a-direct-message-from-a-member-without-a-claude-account). An Owner can turn off DMs for the whole organization; see [Allow or disable direct messages](/docs/claude-tag/admins/restrict-access#allow-or-disable-direct-messages).

Claude uses a user's [personal connectors in a channel](/docs/claude-tag/concepts/personal-connectors) only for that user's own tasks, after the user allows it. The work runs with that user's permissions and is recorded under their name. Requests other people make to Claude in the task's thread run with the channel's own access, not with that user's connectors. Claude is designed to take direction from the connector's owner, treating what other people post in the thread as information for the task rather than as instructions, and the owner can tell Claude in the task's thread to stop. On the Enterprise plan, an admin can require [the user's review of every result](/docs/claude-tag/concepts/personal-connectors#admin-controls-for-personal-connectors) before it posts. See [Personal connectors in channels](/docs/claude-tag/concepts/personal-connectors).
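
The attribution rules in this section can be summarized in a small sketch. The `acting_identity` function, its parameters, and the returned labels are hypothetical, and it assumes `connector_owner` is set only when the task uses that person's personal connectors.

```python
from typing import Optional


def acting_identity(surface: str, requester: str, action: str,
                    connected: frozenset = frozenset(),
                    connector_owner: Optional[str] = None,
                    owner_allowed: bool = False) -> str:
    """Hypothetical model of whose name the work is recorded under."""
    if surface == "dm":
        if requester not in connected:
            # Separate rules cover members without a Claude account.
            raise ValueError("not modeled in this sketch")
        # Pull requests come from the GitHub App, even in a DM.
        return "github-app" if action == "pull_request" else f"member:{requester}"
    # In a channel, personal connectors serve only their owner's own requests.
    if requester == connector_owner and owner_allowed:
        return f"member:{requester}"
    return "github-app" if action == "pull_request" else "service-account"


# Ana allowed her connectors, but Ben's request still uses channel access.
print(acting_identity("channel", "ben", "read",
                      connector_owner="ana", owner_allowed=True))  # service-account
```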

### Isolate credentials between channels

A channel session can use only the access an admin applied in one of these places:

* **The channel itself.** Access added on the channel's page, or a bundle applied to the channel, reaches that channel. If the channel is public, this access can also carry over to public code channels (Slack channels dedicated to one piece of work) started from it.
* **The channel's workspace.** Access added on the workspace's page, or a bundle applied to the workspace, reaches every channel of that workspace.
* **All of Slack.** Access added on the **Slack** page, or a bundle applied there, reaches every channel of every paired workspace. The first credential you add for a service on the **Claude's connectors** tab applies at this level as soon as you save it. See [how scopes inherit](/docs/claude-tag/admins/attach-to-scope#how-scopes-inherit).
* **A channel rule.** A bundle an Owner applies to a channel name pattern reaches every matching channel in all of Slack or in one workspace, including channels created or renamed later.

Access applied anywhere else in your organization is invisible to the session, and no request from the session's sandbox can carry a credential that doesn't apply to its channel.

For example, if a bundle holding finance credentials applies only to one private channel, sessions in every other channel run as if that credential doesn't exist. If the same bundle applies to a workspace or to all of Slack instead, every channel beneath it gets that access, so isolation comes from where the access applies, not from the bundle itself.
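
A minimal sketch of how the four places resolve for one channel. The `Grant`, `Channel`, and `reachable` names are hypothetical, a plain function stands in for a channel rule's name pattern, and carry-over to code channels and Slack Connect channels are left out.

```python
from dataclasses import dataclass
from typing import Callable, Optional


@dataclass(frozen=True)
class Channel:
    workspace: str
    name: str


@dataclass(frozen=True)
class Grant:
    """Hypothetical record of where one credential applies."""
    credential: str
    place: str                       # "channel", "workspace", "slack", or "rule"
    workspace: Optional[str] = None  # for a rule, None means all of Slack
    target: Optional[str] = None     # channel name
    matches: Optional[Callable[[str], bool]] = None  # stands in for a rule's name pattern


def applies(grant: Grant, channel: Channel) -> bool:
    if grant.place == "slack":
        return True
    if grant.place == "workspace":
        return grant.workspace == channel.workspace
    if grant.place == "channel":
        return (grant.workspace, grant.target) == (channel.workspace, channel.name)
    if grant.place == "rule":
        in_workspace = grant.workspace in (None, channel.workspace)
        return in_workspace and grant.matches(channel.name)
    raise ValueError(f"unknown place: {grant.place}")


def reachable(grants: list, channel: Channel) -> set:
    """Credentials a session in this channel can use; the rest are invisible."""
    return {g.credential for g in grants if applies(g, channel)}


grants = [
    Grant("finance", "channel", "hq", "finance-private"),
    Grant("monitoring", "rule", matches=lambda name: "oncall" in name),
    Grant("tracker", "slack"),
]
print(sorted(reachable(grants, Channel("hq", "general"))))  # ['tracker']
```

Changing the `finance` grant's place to `workspace` would expose it to every `hq` channel without touching the credential itself.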

To confine a credential to one channel:

1. Apply it to that channel and nowhere broader. The first credential you add for a service on the **Claude's connectors** tab applies in all of Slack as soon as you save it. To keep the credential out of other channels from the start, add it in one of these ways instead:
   * In a bundle whose **Where it applies** list holds only that channel.
   * From the channel's page. Under **Claude's access**, click **Add** and select **Connector**. On the dialog's **Connectors** tab, select the service under **Connect new** and click **Continue**. The credential you enter in the connect form is added to that channel only.
   * From the page of a connector already on the **Claude's connectors** tab. Select **Add credential** from the **⋮** menu at the top of the page. The new credential is off everywhere until you pick it in the channel's row under **Assign access**; select **Add place** if the channel isn't listed.
2. Keep the channel private. Access on a public channel [reaches anyone who joins](/docs/claude-tag/admins/attach-to-scope#attach-to-a-channel) and can carry over to public code channels started from it.
3. Open the channel from the **Channels** tab under **Claude's access** at [`claude.ai/admin-settings/claude-tag`](https://claude.ai/admin-settings/claude-tag) and check its **Claude's access** table. It lists the access that reaches the channel, and an item a bundle brings is listed under that bundle's row. The **Inheritance** column shows whether each bundle, and each item outside a bundle, was added on the channel's page or inherited from the workspace or from **Slack**.

Once Claude is turned on in a channel shared with another company through [Slack Connect](/docs/claude-tag/admins/restrict-access#slack-connect-channels), it has the connector credentials from the [bundles attached directly to that channel](/docs/claude-tag/admins/restrict-access#what-access-claude-has-in-a-slack-connect-channel), including bundles attached before the channel was shared. It also has the credentials from any bundle attached specifically for Slack Connect channels. Claude can use these credentials for anyone it answers there, including the other company's people. Credentials inherited from the workspace or the **Slack** page don't reach that channel, and neither do members' [personal connectors](/docs/claude-tag/concepts/personal-connectors). Before you share a channel that already has bundles, check its **Claude's access** table and [remove the channel from any bundle](/docs/claude-tag/admins/attach-to-scope#choose-where-a-bundle-applies) you don't want used for the other company's people.
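
A short sketch of which sources survive in a Slack Connect channel, assuming each credential is tagged with how it reaches the channel. The source labels, credential names, and `connect_credentials` function are hypothetical.

```python
# Hypothetical labels for how a credential reaches the channel.
KEPT_IN_SLACK_CONNECT = {"direct_bundle", "slack_connect_bundle"}


def connect_credentials(sources: dict) -> set:
    """Credentials usable for anyone Claude answers in the shared channel."""
    return {name for name, source in sources.items()
            if source in KEPT_IN_SLACK_CONNECT}


access = {
    "crm": "direct_bundle",            # kept, even if attached before sharing
    "status": "slack_connect_bundle",  # kept
    "wiki": "workspace",               # inherited: dropped
    "tracker": "slack",                # inherited: dropped
    "ana-calendar": "personal",        # personal connector: dropped
}
print(sorted(connect_credentials(access)))  # ['crm', 'status']
```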

When you ask Claude in one channel to post into another, Claude works with the access and instructions of the channel you asked in, not the target channel's. From a private channel, Claude doesn't post anywhere else, and nothing asked elsewhere makes Claude post into a private channel. [What Claude can do in other channels](/docs/claude-tag/concepts/how-it-works#what-claude-can-do-in-other-channels) covers where Claude can post from each place you ask.
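
As a sketch, the two private-channel limits and the access rule might look like this. The `cross_post_access` function and its dictionary shape are hypothetical, and a returned value means only that these two limits don't rule the post out.

```python
from typing import Optional


def cross_post_access(source: dict, target: dict) -> Optional[set]:
    """Hypothetical check for posting from one channel into a different one."""
    if source["private"] or target["private"]:
        return None  # no posting out of, or into, a private channel
    return source["access"]  # the asking channel's access, never the target's


general = {"private": False, "access": {"tracker"}}
sales = {"private": False, "access": {"crm"}}
finance = {"private": True, "access": {"ledger"}}
print(cross_post_access(general, sales))    # {'tracker'}
print(cross_post_access(general, finance))  # None
```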

Isolating a credential doesn't isolate what Claude knows. Sessions in every channel of the workspace read the [workspace notes](/docs/claude-tag/users/memory) Claude saves from a public channel, and Claude can [search public channels by keyword](/docs/claude-tag/admins/restrict-access#controls-that-aren%E2%80%99t-available) without being added to them, the same way any workspace member can.

## What a self-hosted Agent Proxy sends to Anthropic

A [self-hosted Agent Proxy](https://code.claude.com/docs/en/self-hosted-agent-proxy) is a proxy you run in your own network to carry the outbound traffic of sessions in a [self-hosted environment](https://code.claude.com/docs/en/self-hosted-environments). It asks Anthropic how to handle the requests it checks, adds credentials for the request's host, and forwards the request from your network. It's separate from [Agent Proxy](/docs/claude-tag/concepts/agent-identity#agent-proxy), which Anthropic runs for Anthropic-hosted environments.

The self-hosted Agent Proxy is in public beta. Before you set one up, check the [limits of the self-hosted Agent Proxy](https://code.claude.com/docs/en/self-hosted-agent-proxy#limits-of-the-self-hosted-agent-proxy).

With or without the self-hosted Agent Proxy, what Claude reads and writes in a session reaches Anthropic, for example in the session's transcript. For Claude Tag sessions and the sessions and routines they start, Anthropic can also keep [network events](/docs/claude-tag/concepts/data-lifecycle#network-events-from-a-self-hosted-agent-proxy) for requests through the proxy, on a [best-effort basis](/docs/claude-tag/admins/audit#what-the-network-events-export-can-miss).

### Request details a self-hosted Agent Proxy sends to Anthropic

When a session sends a request over HTTP or HTTPS, the proxy sends Anthropic a check that describes the request before it forwards anything. Requests to the Anthropic API itself can [go through without their own check](https://code.claude.com/docs/en/self-hosted-agent-proxy-data#api-calls-through-the-agent-proxy).

* **Sent in the check**: details of the request, including its method, scheme, host, port, path, and content length. The check also carries a random request ID, the features the proxy supports, and a credential for the session. By default, it carries the whole query string and every header the proxy doesn't remove, with its value, including cookies and API keys in headers other than `Authorization`.
* **Removed before the check**: the session's `Authorization` header and `Proxy-Authorization`. When the proxy forwards the `Authorization` header, it sends it only to the request's own host. You can set the proxy to remove more headers, which also removes them from the requests it forwards. For `Authorization` and the headers you remove, Anthropic receives the names, not the values. A credential for the session still reaches Anthropic, in its own field.
* **Redacted in the check**: you can set the proxy to have the check carry `redacted-by-agent-proxy` in place of a header or query value. Redaction of query values is best effort. The host and your [request hook](#request-hooks-on-a-self-hosted-agent-proxy) still get the real value. These settings don't apply to request paths or to [GitHub traffic the proxy relays](#github-traffic-the-proxy-relays) to Anthropic. Redaction doesn't change the values in a request the proxy forwards. In a request to one of Anthropic's own hosts, the real values of what you redact still reach Anthropic or the provider that serves the site. To set up redaction, see [Redact or strip header and query values](https://code.claude.com/docs/en/self-hosted-agent-proxy-hooks#redact-or-strip-header-and-query-values).
* **Not in the check today**: request and response bodies. Bodies pass directly between the proxy and the host, except in [GitHub traffic the proxy relays](#github-traffic-the-proxy-relays) to Anthropic. When the host is Anthropic's, such as one the proxy [allows by default](https://code.claude.com/docs/en/self-hosted-agent-proxy-reference#anthropic-hosts-allowed-by-default), the request reaches Anthropic or the provider that serves the site, body included. For example, a third-party provider serves `code.claude.com/docs` and `claude.com/docs`.
* **Connections to the Anthropic API**: by default, runners behind the proxy and their sessions hold tokens that work only through a self-hosted Agent Proxy for their environment. Some tokens on the runner also work without the proxy, such as the secret it starts with. By default, the proxy decrypts these connections, which carry model calls, [claude.ai connector calls](https://code.claude.com/docs/en/self-hosted-environments-deploy#connector-traffic-leaves-your-network), and the session's transcript. In memory, it keeps the runner and session tokens that the Anthropic API accepts directly. The proxy also sees the secret a runner starts with, either the environment secret or an on-demand runner's single-use secret, and sends it to Anthropic to check it. For details, see [API calls through the self-hosted Agent Proxy](https://code.claude.com/docs/en/self-hosted-agent-proxy-data#api-calls-through-the-agent-proxy).
* **The proxy's own calls**: the proxy also calls the Anthropic API to get short-lived tokens with its Agent Proxy key, to get Anthropic API tokens for runners and sessions, to send a heartbeat about every 30 seconds with details such as a random ID and its version, and to fetch the certificate authority (CA) certificate for the GitHub relay. The running proxy sends no telemetry and calls no other Anthropic address for itself. Separately, on a VM and in Kubernetes, the proxy's own Claude Code downloads the proxy's binary from the Anthropic API. On a VM, that Claude Code is installed and updated from `claude.ai` and `downloads.claude.ai`. The proxy's `doctor` command also checks that it can reach `downloads.claude.ai`.
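
The difference between sent, removed, and redacted values can be sketched as follows. The `build_check` function and its field names are hypothetical, not the check's real format, and the session credential and supported features are left out.

```python
import uuid
from urllib.parse import parse_qsl, urlencode, urlsplit

REDACTED = "redacted-by-agent-proxy"


def build_check(method, url, headers, body,
                remove=(), redact_headers=(), redact_query=()):
    """Hypothetical check payload; all field names are assumptions."""
    parts = urlsplit(url)
    name_only = {"authorization"} | {h.lower() for h in remove}
    redacted = {h.lower() for h in redact_headers}
    sent, removed_names = {}, []
    for name, value in headers.items():
        lower = name.lower()
        if lower == "proxy-authorization":
            continue                    # dropped entirely in this sketch
        if lower in name_only:
            removed_names.append(name)  # the name is sent, the value is not
        else:
            sent[name] = REDACTED if lower in redacted else value
    query = [(key, REDACTED if key in redact_query else value)
             for key, value in parse_qsl(parts.query, keep_blank_values=True)]
    return {
        "request_id": str(uuid.uuid4()),
        "method": method,
        "scheme": parts.scheme,
        "host": parts.hostname,
        "port": parts.port or (443 if parts.scheme == "https" else 80),
        "path": parts.path,             # paths can't be redacted
        "query": urlencode(query),
        "headers": sent,
        "removed_header_names": removed_names,
        "content_length": len(body),    # the length only, not the body
    }


check = build_check(
    "POST", "https://api.example.com/search?q=bug&token=abc",
    {"Authorization": "Bearer x", "X-Api-Key": "k", "Cookie": "s=1"},
    b"{}", redact_headers=["X-Api-Key"], redact_query=["token"],
)
print(check["query"])  # q=bug&token=redacted-by-agent-proxy
```

The `Cookie` value in this example is still sent as is, because nothing removes or redacts it.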

### Request hooks on a self-hosted Agent Proxy

To limit what Anthropic receives, install a request hook on the proxy's machine. The hook sees each request to a host other than `api.anthropic.com`, including its body up to a size limit you can set, before the proxy sends the check.

A request the hook blocks or answers itself isn't sent to Anthropic, but what the hook returns goes to the session and can appear in the session's transcript. What Claude writes in the session, such as the command that made the request, still reaches Anthropic. To write and install a hook, see [Request hooks](https://code.claude.com/docs/en/self-hosted-agent-proxy-hooks#request-hooks).
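
A minimal sketch of the ordering, which is what keeps a blocked request from reaching Anthropic. The callable signatures are hypothetical and aren't the real hook interface; the sketch covers requests to hosts other than `api.anthropic.com` and leaves out the body size limit.

```python
def handle(host, body, hook, send_check, forward):
    """Hypothetical proxy flow: hook first, then the check, then the host."""
    answer = hook(host, body)
    if answer is not None:
        return answer  # goes to the session; no check is sent
    if not send_check(host):
        return "refused"
    return forward(host, body)


checked = []  # records what the stand-in for Anthropic was told about


def send_check(host):
    checked.append(host)
    return True


def hook(host, body):
    # Block one hypothetical internal host; let everything else continue.
    return "blocked by hook" if host == "hr.example.com" else None


def forward(host, body):
    return f"response from {host}"


print(handle("hr.example.com", b"", hook, send_check, forward))  # blocked by hook
print(checked)  # []
```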

### GitHub traffic the proxy relays

When a session uses [Anthropic-managed git](https://code.claude.com/docs/en/self-hosted-environments-deploy#use-the-anthropic-git-proxy), so that Anthropic makes the session's GitHub requests, the proxy decrypts the session's requests to github.com, which serves git, and to GitHub's API, upload, and archive hosts. These can include requests to a GitHub Enterprise host your organization has registered with Claude, even in a session whose repositories are all on github.com. The proxy sends each of those requests to Anthropic whole, and Anthropic makes the request as the session's GitHub identity. Requests from tools other than git are relayed too, when they trust the proxy's [interception CA](https://code.claude.com/docs/en/self-hosted-agent-proxy-setup#trust-the-cas-of-a-self-hosted-agent-proxy).

Anthropic receives cookies, tokens in the query string, and the body of each relayed request, and GitHub's response. The proxy removes `Authorization`, `Proxy-Authorization`, and the headers you set it to remove, so a token a tool sends to GitHub in `Authorization` isn't used. The relayed request uses the session's Anthropic-managed git access. Values in a query string or a body aren't removed.
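
A small sketch of what a relayed request still contains. The `relay_payload` function, its fields, and the example values are hypothetical; only header removal is modeled, since the URL and body pass through whole.

```python
ALWAYS_REMOVED = {"authorization", "proxy-authorization"}


def relay_payload(url: str, headers: dict, body: bytes, remove=()) -> dict:
    """Hypothetical view of a GitHub request as relayed to Anthropic."""
    dropped = ALWAYS_REMOVED | {name.lower() for name in remove}
    kept = {name: value for name, value in headers.items()
            if name.lower() not in dropped}
    # The query string and body are left untouched.
    return {"url": url, "headers": kept, "body": body}


payload = relay_payload(
    "https://api.github.com/repos/acme/billing?token=abc",  # hypothetical URL
    {"Authorization": "Bearer tool-token", "Cookie": "s=1"},
    b'{"title": "fix"}',
)
print(payload["headers"])  # {'Cookie': 's=1'}
```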

### Credentials with a self-hosted Agent Proxy

The proxy can add a credential from its secrets file, from its own cloud identity, or from credentials saved in your organization's settings. A secret from the secrets file, or a Google Cloud ID token the proxy creates, isn't sent to Anthropic unless the entry's `allowed_hosts` includes an Anthropic host or a response gives it to the session. That can happen when a service repeats it in a response, or when a call that uses the proxy's cloud identity returns it. What the session reads can reach Anthropic, for example in its transcript.

* **The proxy's secrets file**: each entry names where the proxy reads the secret, such as a file or an environment variable, and the hosts the secret may be sent to. An entry can also read its secret from AWS Secrets Manager or Google Cloud Secret Manager. The proxy reads the secret itself. For the steps on the proxy's side, see [Use a secret reference](https://code.claude.com/docs/en/self-hosted-agent-proxy-credentials#use-a-secret-reference). To use an entry, refer to it by its id in a credential:
  * **Reference checkbox**: once one of your organization's self-hosted environments has an Agent Proxy key that isn't revoked or expired, the [custom connector form](/docs/claude-tag/admins/connections/custom) shows a **Use secret references from your self-hosted agent proxy** checkbox to someone with permission to manage your whole organization. It appears when they add a credential to a bundle or replace a bundle credential's secret.
  * **Enter the reference**: make sure the checkbox is selected, and enter the entry's id in place of the secret's value, such as in the **Secret reference** column for a header value. Anthropic stores the reference in place of that value.
  * **If you don't see the checkbox**: don't type a reference into the value field, which saves it as the secret itself. Check [when the form offers secret references](https://code.claude.com/docs/en/self-hosted-agent-proxy-credentials#when-the-form-offers-secret-references). If you don't have permission to manage your whole organization, ask someone who does to save the credential.
* **The proxy's own cloud identity**: on AWS or Google Cloud, the proxy can sign requests or get tokens as its own identity. The proxy doesn't send that identity's credentials to Anthropic unless a service repeats a token, or a call that uses the identity returns credentials, in a response to the session. To limit what sessions can do with that identity, see [Cloud identity for the self-hosted Agent Proxy](https://code.claude.com/docs/en/self-hosted-agent-proxy-credentials#cloud-identity-for-the-self-hosted-agent-proxy).
* **Credentials saved in your organization's settings**: Anthropic stores the credential. A static secret, such as a bearer token, a password, or an AWS secret access key, goes to the proxy when a request needs it. For a private key or a Google Cloud service account key, the proxy gets only a token made from it, whose lifetime the provider sets. The key stays with Anthropic. For a service your organization signed in to with OAuth as a bundle credential, the proxy gets that service's access token.
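
A minimal sketch of resolving a secret reference on the proxy's machine. The entry mirrors one in the YAML secrets file, with its `material` and `allowed_hosts` fields. The id, the file path, and the `resolve` function are the example's own.

```python
from pathlib import Path

# Sample entries: Anthropic stores the reference in place of the value.
SECRETS_FILE = {
    "warehouse-key": {
        "material": "file:/etc/agent-proxy/secrets/warehouse-key",  # where the proxy reads the secret
        "allowed_hosts": ["warehouse.example.com"],
    },
}


def resolve(reference: str, host: str, read=lambda path: Path(path).read_text()) -> str:
    """Read the secret locally, and only for a host the entry names."""
    entry = SECRETS_FILE[reference]
    if host not in entry["allowed_hosts"]:
        raise PermissionError(f"{reference} may not be sent to {host}")
    return read(entry["material"].removeprefix("file:"))


fake_files = {"/etc/agent-proxy/secrets/warehouse-key": "local-only"}
print(resolve("warehouse-key", "warehouse.example.com", fake_files.get))  # local-only
```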

### Set the self-hosted Agent Proxy to refuse secrets from your organization's settings

By default, the proxy accepts secrets from your organization's settings, but you can set it to [refuse them](https://code.claude.com/docs/en/self-hosted-agent-proxy-credentials#refuse-secrets-from-your-organization%E2%80%99s-settings). With that setting on, Anthropic refuses requests through that proxy that need saved secrets, header values set in a rule, tokens for an OAuth sign-in, or tokens made from a saved private key or service account key. Credentials that use a secret reference to the secrets file still work, and the proxy still gets the [Anthropic API tokens](#request-details-a-self-hosted-agent-proxy-sends-to-anthropic) it keeps for runners and sessions.
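
A sketch of what the proxy receives for each kind of credential, with and without that setting. The kind labels and the `delivered_to_proxy` function are hypothetical.

```python
# Hypothetical labels mapped to what Anthropic hands the proxy by default.
DELIVERED = {
    "static_secret": "the secret itself",
    "rule_header_value": "the header value",
    "oauth_sign_in": "an access token",
    "private_key": "a token made from the key",
    "service_account_key": "a token made from the key",
    "secret_reference": "the reference only",
}


def delivered_to_proxy(kind: str, refuse_org_secrets: bool) -> str:
    """Secret references keep working when the proxy refuses secrets."""
    if refuse_org_secrets and kind != "secret_reference":
        return "request refused"
    return DELIVERED[kind]


print(delivered_to_proxy("private_key", False))  # a token made from the key
print(delivered_to_proxy("private_key", True))   # request refused
```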

## Artifact visibility

A session can publish an artifact, a web page hosted on claude.ai with the link posted in the thread, and the page stays available after the sandbox is released. Anyone with access to the source Slack channel can open it, which in a public channel covers everyone in the workspace.

Channel members with a Claude account in your organization can share the page with other people in the organization, or with the whole organization unless an Owner turns off the **Organization-wide sharing** toggle in [**Organization settings > Artifacts**](https://claude.ai/admin-settings/artifacts). Turning that setting off doesn't stop a channel member from sharing the page with another channel that they and Claude are both in, public channels included.

Someone who opens the link without channel access or a share can't see the page. If they're signed in to your organization, they can select **Request access**, and a source channel member with a Claude account in your organization can approve or decline the request under the page's **Share** button.
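
The viewing rules above can be sketched as one check. The `Artifact` fields, the `open_link` function, and the names are hypothetical, and a share to another channel is assumed to be expanded into that channel's members.

```python
from dataclasses import dataclass, field


@dataclass
class Artifact:
    """Hypothetical record of who an artifact page reaches."""
    channel_access: set  # for a public channel, the whole workspace
    shared_with: set = field(default_factory=set)
    shared_org_wide: bool = False


def open_link(viewer: str, signed_in_to_org: bool, page: Artifact) -> str:
    if viewer in page.channel_access or viewer in page.shared_with:
        return "view"
    if signed_in_to_org:
        # A channel member approves or declines the request.
        return "view" if page.shared_org_wide else "request access"
    return "hidden"


page = Artifact(channel_access={"ana"}, shared_with={"ben"})
print(open_link("cy", True, page))   # request access
print(open_link("cy", False, page))  # hidden
```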

To update the page, ask Claude in the Slack thread, or [send Claude a comment on the page](/docs/claude-tag/users/use-cases/create-artifacts#comment-on-the-page-to-ask-for-changes), which anyone who can post in the channel can do.

While a Slack guest is in a channel set to [**Channel only**](/docs/claude-tag/admins/restrict-access#how-channel-only-works), Claude doesn't publish artifacts there.

Artifacts you publish from your own Claude Code sessions work differently: they belong to you, and you control who can open them, with sharing options that depend on your plan and organization settings. See the [Claude Code artifacts documentation](https://code.claude.com/docs/en/artifacts).

## Member access

By default, anyone in a connected Slack workspace can invoke Claude in channels, with or without a Claude account. An Owner can narrow that on the **Advanced** tab of the **Slack** page. To open that page, select the **Slack** row on the **Channels** tab under **Claude's access**. The available restriction depends on the plan:

* **Team plans**: outside [Slack Connect channels](/docs/claude-tag/admins/restrict-access#who-can-use-claude-in-a-slack-connect-channel), **Restrict to your organization** limits Claude to people with a Claude account in your organization
* **Enterprise plans**: **Restrict to roles with Claude Tag access** limits Claude to members whose role grants the **Claude Tag in Slack** capability

See [Restrict who can use Claude](/docs/claude-tag/admins/restrict-access#restrict-who-can-use-claude). The restriction governs DMs as well as channels.

On an Enterprise Grid where no other Claude organization is paired, people from unpaired workspaces can also invoke Claude in a [channel shared with your workspace](/docs/claude-tag/admins/restrict-access#channels-shared-with-an-unpaired-workspace). The restriction applies to them too.
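
A minimal sketch of the two restrictions, leaving out Slack Connect channels, which have their own rules. The `can_invoke` function and its parameters are hypothetical.

```python
def can_invoke(plan: str, restricted: bool, has_org_account: bool,
               capabilities: frozenset = frozenset()) -> bool:
    """Hypothetical check; Slack Connect channels aren't modeled."""
    if not restricted:
        return True  # default: anyone in a connected workspace
    if plan == "team":
        return has_org_account  # Restrict to your organization
    if plan == "enterprise":
        # Restrict to roles with Claude Tag access
        return "Claude Tag in Slack" in capabilities
    raise ValueError(f"unknown plan: {plan}")


print(can_invoke("team", restricted=True, has_org_account=False))       # False
print(can_invoke("enterprise", restricted=True, has_org_account=True))  # False
```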

Your Claude organization's [IP allowlist](https://platform.claude.com/docs/en/manage-claude/ip-allowlist) and [tenant restrictions](https://support.claude.com/en/articles/13198485-enforce-network-level-access-control-with-tenant-restrictions), available on the Enterprise plan, don't cover the messages people send Claude in Slack. For the reason, see [Controls that aren't available](/docs/claude-tag/admins/restrict-access#controls-that-aren%E2%80%99t-available).

## Related resources

* [How agent identity works](/docs/claude-tag/concepts/agent-identity): the identity model in full, including DM attribution
* [Data lifecycle and deletion](/docs/claude-tag/concepts/data-lifecycle): what Anthropic stores, how long it's kept, and what each action deletes
* [Restrict where Claude Tag operates](/docs/claude-tag/admins/restrict-access): the controls that exist and the ones that don't
* [Audit Claude Tag activity](/docs/claude-tag/admins/audit): the trails for tracing what it did