# Claude Tag settings map
Source: https://claude.com/docs/claude-tag/concepts/settings-map

This page maps where each Claude Tag setting lives: the admin page for access and behavior, the usage page for spend limits, the in-Slack Configure link for channel instructions, and personal connectors for DMs and your own tasks in channels. Claude Managed Agents is configured separately on the Claude Platform.

Claude Tag's settings live on claude.ai, split across a few pages that each own a different kind of setting. Which page you need depends on what you're changing. The table maps each surface to what it controls.

| Surface | Who changes it | What it controls |
| :- | :- | :- |
| [**Organization settings > Claude Tag**](https://claude.ai/admin-settings/claude-tag) | An Owner in your Claude organization, or a [Claude Tag admin](/docs/claude-tag/admins/restrict-access#delegate-claude-tag-administration) on the Enterprise plan | Access, behavior, and restrictions for channels, mostly per [workspace and channel](/docs/claude-tag/concepts/glossary#scope) |
| [Usage page](https://claude.ai/admin-settings/usage/claude-tag) | An admin | Spend limits and each channel's spend against them |
| [Analytics page](https://claude.ai/analytics/claude-tag) | Anyone who can view the Analytics dashboard | Spend trends, projections, and per-channel reports; read-only |
| [**Organization settings > Data and privacy**](https://claude.ai/admin-settings/data-privacy-controls) | On the Enterprise plan, an Owner or a member whose custom role sets **Privacy** to **Can manage** | The [**Retention period for Claude Tag sessions**](/docs/claude-tag/concepts/data-lifecycle#delete-inactive-sessions-automatically) setting |
| The **Configure** link in the footer of any Claude reply in a channel | Channel members (unless an admin restricts editing) and [channel managers](/docs/claude-tag/admins/restrict-access#delegate-channel-setup-to-channel-managers) for their assigned channels | One channel's instructions and whether Claude replies there without an @-mention. Channel managers also set the channel's default model, repositories, connections, and plugins |
| [Your connectors](https://claude.ai/customize/connectors/yours) on your own claude.ai account | You | Which of your personal tools apply in [one-to-one DMs](/docs/claude-tag/concepts/agent-identity#direct-message-channels) and for [your own tasks in a channel](/docs/claude-tag/concepts/personal-connectors) |

Channel memory and routines aren't in the table because you change them by talking to Claude in the channel; see [what anyone can change from the channel](/docs/claude-tag/admins/customize#change-behavior-from-the-channel). Owners can review routines on the **Scheduled work** tab and memory on the **Memory** tab of the [**Activity** page](/docs/claude-tag/admins/audit). Only an Owner can edit or delete memory entries.

## Claude Tag admin settings

Admins configure access, behavior, and restrictions for channels at [`claude.ai/admin-settings/claude-tag`](https://claude.ai/admin-settings/claude-tag). Most settings there apply per scope (a channel, a workspace, or the whole organization), and each scope has its own page on the **Channels** tab under **Claude's access**. A scope without its own setting inherits from its parent, and a channel's setting overrides its workspace's, so two channels can run with different connectors, models, and instructions. Most controls need the Owner role or, on the Enterprise plan, the [**Claude Tag Admin** permission](/docs/claude-tag/admins/restrict-access#delegate-claude-tag-administration); the [permissions table](/docs/claude-tag/admins/restrict-access#permissions-by-role) lists each action and who can take it.
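
The inheritance rule can be pictured as a lookup that walks from the channel up to the organization and stops at the first scope with its own value. The following is a minimal sketch, not a Claude Tag API: the `Scope` class, the scope names, and the model names are hypothetical.

```python
from dataclasses import dataclass, field
from typing import Optional


@dataclass
class Scope:
    """Hypothetical model of an organization, workspace, or channel."""
    name: str
    parent: Optional["Scope"] = None
    settings: dict = field(default_factory=dict)

    def resolve(self, key):
        # Walk channel -> workspace -> organization; the nearest value wins.
        scope = self
        while scope is not None:
            if key in scope.settings:
                return scope.settings[key]
            scope = scope.parent
        return None  # no scope in the chain sets this key


# Hypothetical scopes and model names, for illustration only.
org = Scope("organization", settings={"model": "model-a"})
workspace = Scope("workspace", parent=org)
eng = Scope("eng", parent=workspace, settings={"model": "model-b"})
sales = Scope("sales", parent=workspace)

print(eng.resolve("model"))    # model-b (the channel's own setting)
print(sales.resolve("model"))  # model-a (inherited from the organization)
```

In this sketch, changing the organization's model affects `sales` but not `eng`, because `eng` sets its own.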

* **Bundles**: the connectors, domains, repositories, plugins, and instructions Claude uses in the workspaces and channels a bundle applies to. To add a new connector, plugin, or skill, use the **Claude's connectors** and **Skills and plugins** tabs. See [Give Claude access](/docs/claude-tag/admins/add-connections).
* **Custom instructions**: standing guidance Claude reads in every session on a scope. See [Add custom instructions](/docs/claude-tag/admins/attach-to-scope#add-custom-instructions).
* **Model**: the model that new sessions in a scope start on. Set it in the **Model** row, which appears on the main Claude Tag page for the whole organization and on each workspace's and channel's page. The picker shows the models your organization allows for Claude Code, minus any that Claude Tag doesn't support, so it can omit models you see in Claude Code itself. See [Choose the model for a scope](/docs/claude-tag/admins/customize#choose-the-model-for-a-scope).
* **Auto mode allow rules**: plain sentences that pre-approve actions Claude's permission checker would otherwise flag or stop in a scope's sessions. See [Auto mode allow rules](/docs/claude-tag/admins/customize#auto-mode-allow-rules).
* **Workspace pairing and restrictions**: which Slack workspaces are paired, whether DMs are allowed, guest-channel behavior, which channels Claude can search, who can invoke Claude, whether Claude is on in each scope, and each scope's **Claude Tag version** (some Team plan organizations have a [single on-or-off switch](/docs/claude-tag/admins/workspaces#turn-claude-tag-on-or-off-on-the-team-plan) in place of the per-scope settings). See [Restrict where Claude Tag operates](/docs/claude-tag/admins/restrict-access).
* **Channel name rules**: channel-name patterns that keep Claude out of matching channels, add it automatically to new public channels that match, or attach a bundle to every matching channel. See [Block or auto-join channels by name](/docs/claude-tag/admins/restrict-access#block-or-auto-join-channels-by-name).
* **Personal connectors**: the topics an Owner adds to the sensitive-content check and, on the Enterprise plan, whether Claude holds every result of a member's connector task for that member's review before posting it. These settings apply to the whole organization rather than per scope, and you reach them on the **Personal connectors** tab under **Claude's access**. See [Admin controls for personal connectors](/docs/claude-tag/concepts/personal-connectors#admin-controls-for-personal-connectors).
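
Two of the settings above, the model picker and channel name rules, act as filters. The sketch below shows one way to read them. All function, model, channel, and bundle names are hypothetical. A pattern is written in lowercase plus two wildcards, `*` for any run of characters and `?` for exactly one, and a blocked pattern takes priority over the other rules, except in some Enterprise Grid setups.

```python
from fnmatch import fnmatchcase


def model_picker(allowed_for_claude_code, supported_by_tag):
    """Keep the allowed models that Claude Tag also supports."""
    return [m for m in allowed_for_claude_code if m in supported_by_tag]


def apply_name_rules(channel, is_new_public, rules, already_in=False):
    """Hypothetical evaluator. Patterns use the * and ? wildcards."""
    # A block match overrides auto-join and bundle rules.
    if any(fnmatchcase(channel, p) for p in rules["block"]):
        return {"blocked": True, "auto_join": False, "bundles": []}
    # Auto-join only applies to new public channels.
    auto_join = is_new_public and any(
        fnmatchcase(channel, p) for p in rules["auto_join"]
    )
    # Bundles attach in every matching channel Claude is in.
    bundles = [
        b for p, b in rules["bundles"]
        if (already_in or auto_join) and fnmatchcase(channel, p)
    ]
    return {"blocked": False, "auto_join": auto_join, "bundles": bundles}


# Hypothetical rules, for illustration only.
rules = {
    "block": ["hr-*"],
    "auto_join": ["eng-*"],
    "bundles": [("eng-*", "engineering-tools")],
}

print(model_picker(["model-a", "model-b"], {"model-a"}))  # ['model-a']
print(apply_name_rules("hr-payroll", True, rules)["blocked"])  # True
print(apply_name_rules("eng-api", True, rules)["auto_join"])   # True
```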

## Spend limits and usage

Spend limits live on the usage page at [`claude.ai/admin-settings/usage/claude-tag`](https://claude.ai/admin-settings/usage/claude-tag), separate from Claude Tag admin settings. The usage page holds the organization-wide spend limit, the default spend limit for channels, per-channel limits, and each channel's spend against its limit. If your organization bills through a reseller, this page is not available. See [Set a spend limit](/docs/claude-tag/admins/set-spend-limit) for funding the usage balance and what users see when a limit is reached.
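
A minimal sketch of how the three kinds of limit could fit together follows. The function names, channel names, and amounts are hypothetical.

```python
from decimal import Decimal


def channel_limit(channel, per_channel, default_limit):
    # A channel without its own limit uses the default limit.
    return per_channel.get(channel, default_limit)


def limits_reached(channel, spend, per_channel, default_limit, org_spend, org_limit):
    """Return which limits a channel has hit (hypothetical helper)."""
    reached = []
    limit = channel_limit(channel, per_channel, default_limit)
    if spend.get(channel, Decimal("0")) >= limit:
        reached.append("channel")
    if org_spend >= org_limit:
        reached.append("organization")
    return reached


# Hypothetical amounts, for illustration only.
spend = {"eng": Decimal("150"), "sales": Decimal("50")}
per_channel = {"eng": Decimal("200")}
default_limit = Decimal("50")
org_spend = Decimal("300")
org_limit = Decimal("500")

print(limits_reached("eng", spend, per_channel, default_limit, org_spend, org_limit))    # []
print(limits_reached("sales", spend, per_channel, default_limit, org_spend, org_limit))  # ['channel']
```

In this sketch, `eng` has spent more than `sales` but stays within its own higher limit, while `sales` has reached the default.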

Usage covered by a promotional credit isn't counted on the usage page and shows as \$0.00 there. To see each channel's list-price spend for the current month including covered usage, use the **List price** column of the **Spend by channel** table at [`claude.ai/analytics/claude-tag`](https://claude.ai/analytics/claude-tag).
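
The two pages can therefore report different totals for the same channel. The sketch below illustrates the gap with hypothetical records and helper names.

```python
from decimal import Decimal

# Hypothetical records: (channel, list price, covered by a promotional credit).
records = [
    ("eng", Decimal("12.00"), False),
    ("eng", Decimal("8.00"), True),
    ("sales", Decimal("5.00"), True),
]


def usage_page_total(channel):
    # Covered usage is skipped.
    return sum(
        (price for ch, price, covered in records if ch == channel and not covered),
        Decimal("0.00"),
    )


def list_price_total(channel):
    # The List price column includes covered usage.
    return sum(
        (price for ch, price, _ in records if ch == channel),
        Decimal("0.00"),
    )


print(usage_page_total("eng"), list_price_total("eng"))      # 12.00 20.00
print(usage_page_total("sales"), list_price_total("sales"))  # 0.00 5.00
```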

Spend trends live at [`claude.ai/analytics/claude-tag`](https://claude.ai/analytics/claude-tag), the Claude Tag section of the Analytics dashboard. It shows total and projected spend, spend by channel, and [spend by kind of work](/docs/claude-tag/admins/set-spend-limit#see-spend-by-kind-of-work) for the period you pick, and anyone with permission to view the Analytics dashboard can open it. It has no controls; see [Usage analytics](/docs/claude-tag/admins/restrict-access#usage-analytics).

## The Configure page

Every Claude reply in a channel ends with a footer, and its **Configure** link opens a claude.ai page for that channel; replies in DMs have no Configure link. You can also send [`@Claude !configure`](/docs/claude-tag/users/commands#get-the-link-to-configure-a-channel) in the channel, and Claude replies with a link to the same page.

Anyone in the channel who is also a member of your Claude organization can edit the **Channel instructions** field on that page, unless an admin has [restricted editing to admins](/docs/claude-tag/admins/attach-to-scope#restrict-who-can-set-channel-instructions). The **How Claude participates** setting on the same page controls whether Claude replies in the channel without an @-mention. See [Turn automatic replies on or off](/docs/claude-tag/users/when-claude-responds#turn-automatic-replies-on-or-off).

The page's **Tools and access** tab shows the channel's resolved connections (the ones in effect for that channel) and any allowed domains. Members can see those lists but can't change them there. The same tab's **Plugins** card lists the channel's plugins, and members can add plugins there unless an admin has restricted editing to admins. A **Scheduled tasks** tab lists the channel's routines with each one's schedule, status, and last run.

The Configure page and the **Channel instructions** field on the channel's page in admin settings write the same instructions, so a change from either place is visible in the other. See [Configure Claude for a channel](/docs/claude-tag/users/good-habits#configure-claude-for-a-channel).
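
One way to think about this is as two editors over a single value per channel. The sketch below is only an analogy: the `InstructionsEditor` class, the in-memory store, and the channel name are hypothetical.

```python
class InstructionsEditor:
    """Hypothetical editor that reads and writes a shared per-channel value."""

    def __init__(self, store, channel):
        self.store = store      # shared by every editor
        self.channel = channel

    def read(self):
        return self.store.get(self.channel, "")

    def write(self, text):
        self.store[self.channel] = text


store = {}  # stands in for wherever the instructions are kept
configure_page = InstructionsEditor(store, "eng")
admin_settings = InstructionsEditor(store, "eng")

configure_page.write("Reply in threads.")
print(admin_settings.read())  # Reply in threads.
```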

On the Enterprise plan, an Owner can name [channel managers](/docs/claude-tag/admins/restrict-access#delegate-channel-setup-to-channel-managers) for a channel, and so can a [Claude Tag admin](/docs/claude-tag/admins/restrict-access#delegate-claude-tag-administration) whose role also sets **Identity & Access** to **Can manage**. For channel managers, the Configure page adds editable cards: the channel's default model on the **General** tab, and **GitHub repositories** and **Access bundles** on the **Tools and access** tab.
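
The editing rules in this section can be summarized as a small decision function. This is a sketch with hypothetical function and field names that leaves admins out. It assumes the admin restriction covers all member-editable fields and doesn't apply to a channel's own managers.

```python
# Hypothetical field names for the Configure page's editable controls.
MEMBER_FIELDS = frozenset({"instructions", "participation", "plugins"})
MANAGER_FIELDS = frozenset({"default_model", "repositories", "access_bundles"})


def editable_fields(is_org_member, is_channel_manager, editing_restricted):
    """Return what a non-admin in the channel can edit on its Configure page."""
    if is_channel_manager:
        # Assumption: managers keep edit access even when editing is restricted.
        return MEMBER_FIELDS | MANAGER_FIELDS
    if is_org_member and not editing_restricted:
        return MEMBER_FIELDS
    # Assumption: the restriction removes every member-editable field.
    return frozenset()


print(sorted(editable_fields(True, False, False)))
# ['instructions', 'participation', 'plugins']
print(sorted(editable_fields(True, False, True)))
# []
```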

## Personal connectors on claude.ai

Connectors you add to your own claude.ai account, listed in [your connectors](https://claude.ai/customize/connectors/yours), apply in one-to-one DMs with Claude, because [a DM runs on your own account](/docs/claude-tag/concepts/agent-identity#direct-message-channels). A channel session uses the connections an admin attached to it. Claude can also [use your personal connectors there](/docs/claude-tag/concepts/personal-connectors) for your own tasks, after you allow it. Slack has no connector settings of its own.
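
Which connections Claude can use thus depends on where the conversation happens. A minimal sketch follows, with hypothetical function and connector names. A one-to-one DM uses your own account's connectors, and in a channel Claude can also use them for your own tasks after you allow it.

```python
def available_connections(place, admin_attached, personal,
                          own_task=False, personal_allowed=False):
    """Hypothetical helper; place is "dm" (one-to-one) or "channel"."""
    if place == "dm":
        # A one-to-one DM runs on your own account and uses its connectors.
        return set(personal)
    tools = set(admin_attached)
    if own_task and personal_allowed:
        # Claude can also use your personal connectors for your own task.
        tools |= set(personal)
    return tools


# Hypothetical connector names, for illustration only.
admin_attached = ["team-wiki"]
personal = ["my-calendar"]

print(sorted(available_connections("dm", admin_attached, personal)))
# ['my-calendar']
print(sorted(available_connections("channel", admin_attached, personal)))
# ['team-wiki']
print(sorted(available_connections("channel", admin_attached, personal,
                                   own_task=True, personal_allowed=True)))
# ['my-calendar', 'team-wiki']
```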

See [connectors on claude.ai](/docs/connectors/getting-started) for setting one up, and [the troubleshooting entry](/docs/claude-tag/users/troubleshooting#a-connector-works-on-claude-ai-but-not-in-slack) if a connector you use on claude.ai is missing in Slack.

## Claude Tag versus Claude Managed Agents

[Claude Managed Agents](https://platform.claude.com/docs/en/managed-agents/overview) is a separate product for developers: a pre-built agent harness that runs in managed infrastructure. You configure it on the Claude Platform through the Managed Agents API, and access requires a Claude API key. An agent there is defined by its model, system prompt, tools, MCP servers, and skills. Environments determine where its sessions run (a cloud sandbox, or a self-hosted sandbox on your own infrastructure), and scheduled deployments run it on a cron schedule.

The two products don't share settings. Nothing in Claude Tag admin settings configures a Managed Agent, and an agent defined on the Claude Platform doesn't change how Claude behaves in Slack.

## Related resources

* [Customize Claude Tag](/docs/claude-tag/admins/customize): the layers that shape Claude's behavior in a channel and who sets each one
* [How agent identity works](/docs/claude-tag/concepts/agent-identity): why channels and DMs use different access
* [Set up Claude Tag](/docs/claude-tag/admins/setup-overview): pair a workspace, launch, and give Claude access